# Answer data questions
Source: https://claude.com/docs/claude-tag/users/use-cases/answer-data-questions

Claude Tag answers data questions in the Slack thread where they are asked. This page covers warehouse queries with charts, scheduled metric reports, and charts built from channel history alone.

## How data-question prompts work

This page is for teams who answer questions from a data warehouse (the database where your analytics tables live, like BigQuery or Snowflake). These prompts turn a question asked in Slack into a query and a chart.

Each prompt below is a Slack message. Paste it in the channel where the metrics get discussed. Claude queries the warehouse or reads the channel history, posts progress in that thread, and posts the result there too. The result is a chart with a short answer, returned once or on a schedule depending on the prompt.

## Check the channel's connections

Confirm that the channel has the connection below by asking `@Claude what can you access from this channel?`. If it's missing, an admin can [add the connection](/docs/claude-tag/admins/add-connections).

| Connection | Examples | Why it matters here |
| :- | :- | :- |
| Data warehouse | BigQuery, Snowflake | Required for warehouse questions. Runs the queries behind those charts |

## Prompts to paste

### Chart a metric on demand

When a thread is debating something a number would settle, ask in the channel where the metrics get discussed.

```text wrap theme={null}
@Claude show signup growth by week for the last quarter, and explain the two dips people were debating above.
```
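
To show the kind of work this prompt asks for, here is a minimal sketch of counting signups by week and finding the two largest drops. It is not the query Claude runs: SQLite stands in for the warehouse, the `signups` table, its `created_at` column, and the helper functions are hypothetical, weeks are assumed to start on Monday, and the numbers are made up.

```python
import sqlite3
from datetime import date, timedelta

# Assumption: SQLite stands in for the warehouse; `signups.created_at` is hypothetical.
# 'weekday 0' moves forward to Sunday, and '-6 days' steps back to that week's Monday.
WEEKLY_SIGNUPS_SQL = """
SELECT date(created_at, 'weekday 0', '-6 days') AS week_start,
       COUNT(*) AS signups
FROM signups
WHERE created_at >= ? AND created_at < ?
GROUP BY week_start
ORDER BY week_start
"""


def weekly_growth(conn, start, end):
    """Hypothetical helper: return (week_start, signups, change vs. prior row)."""
    rows = conn.execute(WEEKLY_SIGNUPS_SQL, (start, end)).fetchall()
    growth, previous = [], None
    for week_start, count in rows:
        # The first week has nothing to compare against.
        change = None if previous is None else (count - previous) / previous
        growth.append((week_start, count, change))
        previous = count
    return growth


def largest_dips(growth, n=2):
    """Hypothetical helper: the n weeks with the steepest relative drop."""
    drops = [row for row in growth if row[2] is not None and row[2] < 0]
    return sorted(drops, key=lambda row: row[2])[:n]


# Made-up sample data: six weeks starting Monday 2024-01-01.
conn = sqlite3.connect(":memory:")
conn.execute("CREATE TABLE signups (created_at TEXT)")
for week, total in enumerate([10, 12, 6, 11, 9, 14]):
    monday = date(2024, 1, 1) + timedelta(weeks=week)
    for i in range(total):
        day = monday + timedelta(days=i % 7)  # spread signups across the week
        conn.execute("INSERT INTO signups VALUES (?)", (day.isoformat(),))

growth = weekly_growth(conn, "2024-01-01", "2024-02-12")
for week_start, count, change in largest_dips(growth):
    print(f"{week_start}: {count} signups ({change:+.0%})")
# 2024-01-15: 6 signups (-50%)
# 2024-01-29: 9 signups (-18%)
```

A count like this locates the dips but doesn't explain them. In this sketch, a week with no signups produces no row at all, so it would need to be filled in with a zero before charting.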

### Schedule a recurring metrics report

When the team checks the same numbers every morning, schedule the post. One message sets up the recurring report.

```text wrap theme={null}
@Claude every morning at 8, post yesterday's key metrics as a chart with a two-line summary of anything unusual.
```

Naming the format, here a chart plus two lines, keeps a recurring post scannable instead of letting it grow each day. To list or cancel scheduled work later, see [Manage standing work](/docs/claude-tag/users/proactivity#manage-standing-work).
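
The prompt leaves "anything unusual" open to interpretation. As a rough sketch of one possible reading, the code flags a metric when yesterday's value sits more than two standard deviations from its recent average, then writes exactly two lines. The z-score rule, the threshold, the metric names, the helper functions, and the values are all assumptions for illustration, not how Claude decides what to report.

```python
from statistics import mean, stdev


def unusual_metrics(history, yesterday, threshold=2.0):
    """Hypothetical helper: flag values far from their recent average.

    Assumption: "unusual" means more than `threshold` standard deviations away.
    Each history list needs at least two values.
    """
    flagged = []
    for name, value in yesterday.items():
        center, spread = mean(history[name]), stdev(history[name])
        if spread == 0:
            # A flat history makes any change stand out.
            is_unusual = value != center
        else:
            is_unusual = abs(value - center) / spread > threshold
        if is_unusual:
            flagged.append((name, value, center))
    return flagged


def two_line_summary(flagged, total):
    """Hypothetical helper: a headline plus one detail line, never more."""
    headline = f"{len(flagged)} of {total} metrics outside the usual range."
    details = [
        f"{name}: {value:,.0f} vs. typical {center:,.0f}"
        for name, value, center in flagged
    ]
    return headline + "\n" + ("; ".join(details) or "Nothing unusual yesterday.")


# Made-up sample data: the previous seven days and yesterday's value.
history = {
    "signups": [100, 104, 98, 102, 96, 100, 100],
    "active_users": [500, 510, 490, 505, 495, 500, 500],
}
yesterday = {"signups": 61, "active_users": 503}

summary = two_line_summary(unusual_metrics(history, yesterday), len(yesterday))
print(summary)
# 1 of 2 metrics outside the usual range.
# signups: 61 vs. typical 100
```

If the team already has a definition of unusual, stating it in the prompt removes the ambiguity.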

### Chart from Slack alone

Not every chart requires a connection, because channel history is data. Claude can chart request volume in a triage channel, or how long requests waited for a first reply.

```text wrap theme={null}
@Claude chart the volume of requests in this channel by week, and how long each waited for a first reply.
```

Anyone in the thread can ask for a different cut of the same data.
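
Both numbers in the request-volume prompt can be derived from message timestamps. The following is a minimal sketch, assuming every top-level message is a request, weeks start on Monday, and the first reply is the earliest thread reply from someone other than the requester. The `Message` type and helper functions are hypothetical (they are not Slack's data model or Claude's method), and the messages are made up.

```python
from collections import Counter
from dataclasses import dataclass
from datetime import datetime, timedelta
from typing import Optional


@dataclass(frozen=True)
class Message:
    """Hypothetical message shape, not Slack's API format."""
    id: str
    author: str
    sent_at: datetime
    parent_id: Optional[str] = None  # None marks a top-level message


def weekly_volume(messages):
    """Count top-level messages (assumed to be requests) per Monday-start week."""
    counts = Counter()
    for m in messages:
        if m.parent_id is None:
            day = m.sent_at.date()
            counts[day - timedelta(days=day.weekday())] += 1
    return dict(sorted(counts.items()))


def first_reply_waits(messages):
    """Map each request id to its wait for a first reply, or None if unanswered."""
    requests = {m.id: m for m in messages if m.parent_id is None}
    waits = {request_id: None for request_id in requests}
    for m in messages:
        request = requests.get(m.parent_id)
        # Assumption: a requester replying to their own thread doesn't count.
        if request is None or m.author == request.author:
            continue
        wait = m.sent_at - request.sent_at
        if waits[request.id] is None or wait < waits[request.id]:
            waits[request.id] = wait
    return waits


# Made-up channel history.
messages = [
    Message("a", "ana", datetime(2024, 1, 2, 9, 0)),
    Message("a1", "ana", datetime(2024, 1, 2, 9, 5), parent_id="a"),
    Message("a2", "ben", datetime(2024, 1, 2, 9, 30), parent_id="a"),
    Message("b", "cam", datetime(2024, 1, 4, 14, 0)),
    Message("b1", "ben", datetime(2024, 1, 4, 16, 0), parent_id="b"),
    Message("c", "ana", datetime(2024, 1, 9, 10, 0)),
]

for week_start, count in weekly_volume(messages).items():
    print(week_start, count)
# 2024-01-01 2
# 2024-01-08 1

for request_id, wait in first_reply_waits(messages).items():
    print(request_id, wait)
# a 0:30:00
# b 2:00:00
# c None
```

Keeping unanswered requests as `None` instead of dropping them stops them from disappearing from the wait-time chart.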

## Related resources

> [Watch monitors and alerts](/docs/claude-tag/users/use-cases/watch-monitors)
>
> When the question is about systems, not metrics

> [Set up routines](/docs/claude-tag/users/proactivity)
>
> Recurring reports

> [Self-service data analytics](https://claude.com/blog/self-service-data-analytics-in-slack-how-anthropic-deploys-claude-tag-for-ad-hoc-questions)
>
> How Anthropic answers ad-hoc data questions in Slack with Claude