# Catch up
Source: https://claude.com/docs/claude-tag/users/use-cases/catch-up

Claude Tag summarizes Slack threads and channels on demand. Get a one-off recap, schedule a morning rollup of open threads, or see what's waiting on you.

## How catch-up prompts work

Each prompt below is a Slack message. Paste it in any channel Claude is in. Claude reads the channel or thread history, posts progress in that thread, and delivers the recap there too. The result is always a summary of what was said, posted once or on a morning schedule depending on the prompt.

## Check the channel's connections

This use case needs no connections; it works on Slack history alone. To see what the channel can reach, ask `@Claude what can you access from this channel?`. If a connection is missing, an admin can [add it](/docs/claude-tag/admins/add-connections).

## Prompts to paste

### Get a one-off recap

A thread ran to forty replies overnight, or you skipped a channel for a week. Ask for the catch-up you need.

```text wrap theme={null}
@Claude catch me up on this channel since Monday.
```

```text wrap theme={null}
@Claude what got decided in this thread, and what's still open?
```

```text wrap theme={null}
@Claude summarize what I missed last week, grouped by topic.
```

Each prompt bounds the work with a time window, a single thread, or a grouping, so the summary comes back in a shape you can check against the original messages.
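You can also try stacking bounds in one message. The prompt below is a sketch that combines a time window with a grouping, assuming Claude applies both constraints together. The wording is illustrative rather than fixed syntax, and `[day]` is a hypothetical placeholder to replace before sending.

```text wrap theme={null}
@Claude catch me up on this channel since [day], grouped by topic. For each topic, list what got decided, what's still open, and anything that looks like it's waiting on me.
```

Asking for the same three items under every topic gives the recap a repeating layout, which should make an empty or missing item easier to spot.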

### Schedule a daily recap

If the first stretch of every morning goes to re-reading channels, schedule the recap instead. One message sets up a rollup that posts before you start the day.

```text wrap theme={null}
@Claude every weekday at 9am, post a summary of open threads in this channel and anything that looks like it's waiting on someone.
```

The phrase "waiting on someone" makes the rollup surface pending actions instead of only recapping yesterday. To list or cancel scheduled work later, see [Manage standing work](/docs/claude-tag/users/proactivity#manage-standing-work).
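The scheduled prompt has two parts, a schedule and a description of what to post, so you can likely tighten the second part without touching the first. The variant below is a sketch, assuming Claude follows ordering and grouping requests in a scheduled message the way it does in a one-off recap. `[time]` is a hypothetical placeholder to replace before sending.

```text wrap theme={null}
@Claude every weekday at [time], post a summary of open threads in this channel, grouped by topic. Put anything that looks like it's waiting on someone first, and name who it's waiting on.
```

Leading with the waiting items keeps the actions at the top, so a quick skim of the rollup still catches them.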

## Related resources

> [Turn threads into docs and tickets](/docs/claude-tag/users/use-cases/create-artifacts)
>
> When the catch-up should become an artifact

> [Set up routines](/docs/claude-tag/users/proactivity)
>
> Scheduling and triggers