# Turn threads into docs and tickets
Source: https://claude.com/docs/claude-tag/users/use-cases/create-artifacts

Claude Tag turns a Slack discussion into the artifact you name. This page covers replies you can send, decision docs, status memos, filed tickets, hosted web pages, page comments that reach Claude, and a capture-channel pattern.

## How artifact prompts work

An artifact here is a generated document, page, chart, or file Claude posts or links in the thread for the team to use, as opposed to a chat reply.

Each prompt below is a Slack message. Paste it in the thread or channel you want turned into an artifact. Claude reads the discussion, posts progress in that thread, and delivers the draft there too. The prompt determines what you get back, so each one below names its artifact: a decision doc, a customer reply, a filed ticket, a planning outline, or a hosted web page.

## Check the channel's connections

The table below lists the connections these prompts use. Ask `@Claude what can you access from this channel?` to see which ones the channel has; an admin can [add a connection](/docs/claude-tag/admins/add-connections) the channel is missing.

| Connection | Examples | Why it matters here |
| :- | :- | :- |
| None required | n/a | Drafting works on Slack content alone |
| Issue tracking | Linear, Jira, Asana | Optional. Files tickets from the draft |

## Prompts to paste

### Draft from one thread

Use these prompts when the thread has settled the question and what's missing is the doc, the customer reply, or the ticket. Name the artifact in the thread where the discussion happened.

```text wrap theme={null}
@Claude turn this thread into a one-page decision doc: what we decided, the options we rejected, and why.
```

```text wrap theme={null}
@Claude draft a reply I can send to the customer based on this discussion. Keep it under 150 words.
```

```text wrap theme={null}
@Claude file this thread as a ticket, assign it to the owner we discussed above, and post the link here.
```

Name the format and the length: "a doc" gets you a guess, while "a one-pager with a decision section" gets you the artifact.
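
The same habit applies to a status memo. Here is one way to phrase it, naming the format, the length, and the sections; the word limit and section names are example choices, not required wording.

```text wrap theme={null}
@Claude turn this thread into a status memo under 300 words, with sections for progress, blockers, and next steps.
```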

### Ask for a hosted page

When the deliverable is a page people open, like a dashboard or a status page, ask for one. Claude publishes it as a web page hosted on claude.ai, posts the link in the thread, and updates it when you ask in the same thread.

```text wrap theme={null}
@Claude build a status page from the open items in this channel and post the link here.
```

Anyone with access to the source channel can open the page; [artifact visibility](/docs/claude-tag/concepts/security-and-data#artifact-visibility) covers the access model.
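
To update the page later, reply in the thread where Claude posted the link. A follow-up might read like this, assuming a status page built from open items; the wording and the changes requested are illustrative.

```text wrap theme={null}
@Claude update the status page: remove the items that are now closed and add any new open items from this channel.
```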

### Comment on the page to ask for changes

After Claude publishes a page from a channel or a thread, it keeps watching that page for comments. Open the page, start a comment on the part you want changed, and either send the comment with **Send to Claude** or mention `@claude` in it. The comment reaches the Claude session behind the Slack thread that published the page, even if that thread has been quiet for a while.

Claude answers in the comment thread on the page, in the Slack thread, or both. When the comment asks for a change, Claude edits the page and publishes the update to the same link, so everyone with the page open sees it.

```text wrap theme={null}
@claude the churn figure in the summary table is from July. Pull the August number and update the chart to match.
```

Anyone who can open the page can comment on it, and anyone who can post in the source Slack channel can send a comment to Claude. To stop comments on a page from reaching Claude, ask Claude in the Slack thread to stop watching that page.
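
A plain request in the Slack thread is what that step calls for. The phrasing here is one example rather than a fixed command, and it assumes the page in question is a status page.

```text wrap theme={null}
@Claude stop watching the status page you posted above for comments.
```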

Comments reach Claude on pages it published from a channel or from a thread in a channel. For a page Claude published in a direct message, or an artifact you published from your own Claude Code session and linked in Slack, ask for changes in the conversation where the page was made.

If a comment you sent goes unanswered, ask in the Slack thread. A message there reaches Claude whether or not Claude is still watching the page, and Claude can pick the page back up from the link it posted.
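
A follow-up for an unanswered comment might look like this, reusing the churn example above; the wording is illustrative.

```text wrap theme={null}
@Claude my comment on the page you linked above went unanswered. The churn figure in the summary table is from July. Pull the August number and update the chart to match.
```

Restating the change in the Slack message means the request stands on its own, without depending on the original comment.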

### Keep a capture channel

Planning inputs often arrive over a month, not in one sitting. Forward messages and ideas to one channel as you find them, then ask for a synthesis when you need the artifact.

```text wrap theme={null}
@Claude go through everything posted in this channel this month and synthesize it into an outline for the planning doc.
```

## Related resources

> [Catch up](/docs/claude-tag/users/use-cases/catch-up)
>
> When you need the summary, not the artifact

> [Good habits](/docs/claude-tag/users/good-habits)
>
> How to specify outputs that come back right