# Find answers in your docs
Source: https://claude.com/docs/claude-tag/users/use-cases/find-answers

Claude Tag finds answers in connected docs and replies in the thread. This page covers policy lookups, runbook checks, prior decisions, and answers drawn from the Slack channel alone.

## How answer-finding prompts work

Each prompt below is a Slack message. Paste it in the channel where the question came up. Claude searches the connected docs or the channel history, posts progress in that thread, and replies there with the answer. The answer always comes with its source, so you can open what Claude read.
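
Most of the prompts on this page share a rough shape: a question, then a request for the evidence behind the answer. A minimal template is sketched here; the bracketed parts are placeholders for your own words, not required syntax.

```text wrap theme={null}
@Claude [your question]? [Ask for the evidence: name the doc, quote the section, or give the date.]
```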

## Check the channel's connections

Confirm that the channel has the connection listed below by asking `@Claude what can you access from this channel?`. If it's missing, an admin can [add a connection](/docs/claude-tag/admins/add-connections).

| Connection | Examples | Why it matters here |
| :- | :- | :- |
| Knowledge and docs | Google Drive, Notion, Confluence | Lets Claude search the docs where the answers live. Required for those sources; answers from channel history alone need no connection |

## Prompts to paste

### Look up a policy

A customer asks about data retention and you need the policy, not a recollection. Ask in the channel where the question came up.

```text wrap theme={null}
@Claude what's our policy on data retention, and which doc says so?
```

Asking for the doc keeps the answer checkable: you can open it and compare it with the reply.
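
If you suspect more than one doc covers the same policy, a variation like this one may help surface conflicts. It's a suggested wording, and `[topic]` is a placeholder to replace.

```text wrap theme={null}
@Claude what's our policy on [topic]? If more than one doc covers it, list each one and note where they disagree.
```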

### Check a named document

Launch is close, and you need to know whether the plan covers the EU rollout without re-reading it. Name the document and ask the question.

```text wrap theme={null}
@Claude does the launch plan cover the EU rollout? Quote the relevant section if it's there.
```

"Quote the relevant section" turns a yes/no into evidence.
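
The same pattern should carry over to a runbook check. This sketch assumes the runbook lives in a connected source; `[runbook name]` and `[scenario]` are placeholders for your own.

```text wrap theme={null}
@Claude does the [runbook name] runbook cover [scenario]? Quote the relevant steps if they're there.
```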

### Find the latest version

The pricing deck gets recreated every quarter, and the link you saved is two versions old. Ask for the current one.

```text wrap theme={null}
@Claude find the latest pricing deck and post where it lives.
```
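
To check that the result really is the current version, you can try asking for a date too. This assumes the connected source shows when the file last changed; `[document name]` is a placeholder.

```text wrap theme={null}
@Claude find the latest [document name], post where it lives, and tell me when it was last updated.
```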

### Answer from the channel alone

Without any connection, Claude can still answer from the channel's own history.

```text wrap theme={null}
@Claude what did this channel decide about the retention policy, and when?
```

Answers come from this channel's history and [memory](/docs/claude-tag/users/memory).
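
To read the original discussion yourself, you might also ask for the messages behind the decision. This is a suggested wording that assumes the discussion happened in this channel; `[topic]` is a placeholder.

```text wrap theme={null}
@Claude what did this channel decide about [topic]? Quote the messages where it was decided.
```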

## Related resources

> [card] [Catch up](/docs/claude-tag/users/use-cases/catch-up)
>
> The same mechanism pointed at "what did I miss"

> [card] [What Claude Tag remembers](/docs/claude-tag/users/memory)
>
> How channel knowledge accumulates