# Fix bugs
Source: https://claude.com/docs/claude-tag/users/use-cases/fix-bugs

Claude Tag takes a bug report from Slack to a draft pull request. This page covers reproducing the issue, watching a bug channel, finding a root cause, and following CI to green.

## How bug-fix prompts work

This page is for engineering teams. A pull request is a proposed code change opened for review. Claude opens pull requests under its own GitHub identity, so they appear in your review queue like any other.

Each prompt below is a Slack message. Paste it in the channel or thread where the bug lives; Claude works on it in an isolated workspace and posts both its progress and the result in that thread. The result depends on the prompt, and each section below says what it returns: a draft pull request, a root-cause writeup, or a standing watch that triages new reports as they arrive. Anything Claude opens on GitHub is authored by the Claude GitHub App.

## Check the channel's connections

Confirm that the channel has the connection below by asking `@Claude what can you access from this channel?`. If it's missing, an admin can [add a connection](/docs/claude-tag/admins/add-connections).

| Connection | Examples | Why it matters here |
| :- | :- | :- |
| Code | GitHub | Required. Reads the repo and opens draft pull requests |

## Prompts to paste

### Fix a reported bug

A bug report arrives with reproduction steps, and nobody is free to take it. This prompt gets you a draft pull request with the fix, linked back to the thread. Name the repository in the prompt so it's cloned before work starts.

```text wrap theme={null}
@Claude in acme/data-pipeline, reproduce the bug in this thread, fix it, and open a draft PR. Done means CI is green and the PR links back here.
```

The definition of done (CI is green and the PR links back) gives the session a finish line it can check itself against.
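
A minimal sketch of why that finish line is checkable: both halves reduce to yes-or-no questions. This illustrates the prompt's wording, not how Claude evaluates it. The `PullRequest` type and the `is_done` helper are this example's own.

```python
from dataclasses import dataclass


@dataclass
class PullRequest:
    """Hypothetical summary of a draft PR; not a GitHub or Claude API type."""

    check_results: list[str]  # one status per CI check; "success" means passed
    links: list[str]  # URLs the PR links to


def is_done(pr: PullRequest, thread_url: str) -> bool:
    """Hypothetical check for "CI is green and the PR links back here"."""
    # A PR with no checks yet is not green, so require at least one result.
    ci_green = bool(pr.check_results) and all(
        result == "success" for result in pr.check_results
    )
    links_back = thread_url in pr.links
    return ci_green and links_back
```

A looser goal like "fix it properly" has no equivalent test, so the session has to guess when to stop.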

The pull request appears under the Claude GitHub App and links back to the Slack thread it came from. See [how agent identity works](/docs/claude-tag/concepts/agent-identity#agent-access).

### Move a bug report to the owning team's channel

A report that landed in a general channel belongs with the team that owns the code. Fork the thread into their channel and put the fix prompt in the fork, so the owners see the work as it happens and the original thread gets a link to follow.

```text wrap theme={null}
@Claude !fork #data-platform in acme/data-pipeline, reproduce the bug described in the linked thread, fix it, and open a draft PR. Done means CI is green and the PR links back here.
```

Both channels must be public, and you and Claude must both be members of the target channel. See [Fork a thread](/docs/claude-tag/users/commands#fork-a-thread).
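
Those requirements amount to four checks you can run through before forking. A rough sketch, assuming a hypothetical `Channel` type and `fork_blockers` helper; neither is a Slack or Claude API, and the messages are illustrative.

```python
from dataclasses import dataclass


@dataclass(frozen=True)
class Channel:
    """Hypothetical view of a Slack channel, for illustration only."""

    name: str
    is_public: bool
    members: frozenset[str]


def fork_blockers(source: Channel, target: Channel, requester: str) -> list[str]:
    """Hypothetical helper: list every unmet requirement; empty means none."""
    blockers = []
    # Both channels must be public.
    for channel in (source, target):
        if not channel.is_public:
            blockers.append(f"{channel.name} is not public")
    # The requester and Claude must both be in the target channel.
    for member in (requester, "Claude"):
        if member not in target.members:
            blockers.append(f"{member} is not in {target.name}")
    return blockers
```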

### Watch a bug channel

Reports arrive faster than the team triages them. This standing prompt has Claude watch the channel and open draft pull requests for anything it can reproduce.

```text wrap theme={null}
@Claude when a bug report lands in this channel, try to reproduce it. If you can, open a draft PR and tag the area owner; if you can't, reply with what you tried.
```

Because the prompt covers both the can and can't cases, every report gets a reply: either a draft pull request or a list of what was tried. To list or cancel scheduled work later, see [Manage standing work](/docs/claude-tag/users/proactivity#manage-standing-work).
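
A minimal sketch of the two branches in that prompt, showing that neither one ends in silence. The `Attempt` type, the `triage_reply` helper, and the reply wording are hypothetical; they model the prompt's logic rather than what Claude runs.

```python
from dataclasses import dataclass
from typing import Optional


@dataclass
class Attempt:
    """Hypothetical outcome of trying to reproduce one bug report."""

    steps_tried: list[str]
    draft_pr_url: Optional[str] = None  # assumed: set only when the bug reproduced


def triage_reply(attempt: Attempt, area_owner: str) -> str:
    """Hypothetical helper: build the thread reply for either branch."""
    if attempt.draft_pr_url is not None:
        # "If you can": share the draft and tag the area owner.
        return f"Reproduced. Draft PR: {attempt.draft_pr_url} (@{area_owner})"
    # "If you can't": report what was tried so a person can continue from there.
    steps = "\n".join(f"- {step}" for step in attempt.steps_tried)
    return f"Couldn't reproduce. Tried:\n{steps}"
```

Without the second clause, the prompt wouldn't say what to do with a report that can't be reproduced.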

### Diagnose a failure without a fix

Not every failure needs a pull request. Ask for the diagnosis alone, and the decision about what to do with it stays with the team.

```text wrap theme={null}
@Claude why is this failing? Trace it to a cause and post what you find. Diagnosis only, no fix.
```

Naming the deliverable, a cause rather than a patch, keeps the session from jumping ahead to code changes nobody asked for.

### See a pull request through CI

Once a pull request exists, whether Claude or a person opened it, Claude can watch it so you don't have to keep refreshing the page. It subscribes to that pull request and posts when CI status changes.

```text wrap theme={null}
@Claude watch PR #482 in acme/data-pipeline. When CI finishes, post the result here, and tag me if anything failed.
```

"Tag me if anything failed" is the filter. Green runs land quietly in the thread, and only a failure interrupts you.
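
One way to read that filter as logic: wait until CI finishes, always post the result, and add a mention only on failure. This is a sketch of the prompt's wording; the `ci_message` helper, the status strings, and the message text are assumptions, not GitHub or Claude APIs.

```python
from typing import Optional


def ci_message(pr_number: int, results: dict[str, str], requester: str) -> Optional[str]:
    """Hypothetical helper. `results` maps check name to an assumed status:
    "pending", "success", or "failure"."""
    # "When CI finishes": post nothing until checks exist and none are pending.
    if not results or "pending" in results.values():
        return None
    failed = sorted(name for name, status in results.items() if status != "success")
    if failed:
        # "Tag me if anything failed": the mention is what interrupts you.
        return f"@{requester} CI failed on PR #{pr_number}: {', '.join(failed)}"
    # Green runs still post, but without a mention.
    return f"CI passed on PR #{pr_number}."
```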

For repository conventions that should hold across every session that touches the code, like where files go or what a pull request must include, see [Make repo conventions stick](/docs/claude-tag/users/good-habits#teach-claude-something-that-sticks).

## Related resources

> [Watch monitors and alerts](/docs/claude-tag/users/use-cases/watch-monitors)
>
> Catching the problem before the bug report

> [Good habits](/docs/claude-tag/users/good-habits)
>
> Definitions of done for code tasks