# Claude Tag for marketing teams
Source: https://claude.com/docs/claude-tag/users/use-cases/marketing-team

Claude Tag recipes for marketing teams in Slack, covering policy answers in an intake channel, campaign channel recaps and send-ready drafts, lead and campaign state from the CRM, a weekly metrics digest, and brand voice rules saved to channel memory.

## How marketing prompts work

This page is for marketing teams. The recipes below run in the channels where marketing work already happens, like an intake channel where other teams post requests, a campaign channel during a launch, and the channel where lead numbers get discussed.

Each prompt below is a Slack message. You paste it in the channel where that work lives, and Claude posts its progress and the result in that thread. Each recipe names what you get back, like an answer with the doc it came from, a channel recap, a send-ready draft, a list of CRM records, or a scheduled digest.

## Check the channel's connections

Ask `@Claude what can you access from this channel?` to confirm the channel has the connections below. If one is missing, an admin can [add a connection](/docs/claude-tag/admins/add-connections). Each recipe below names the connection it uses.

| Connection | Examples | Why it matters here |
| :- | :- | :- |
| None | — | Recaps, drafts, and brand voice rules work on Slack content alone |
| Knowledge and docs | Google Drive, Notion, Confluence | Answers policy and process questions from the docs where they're written |
| Go-to-market | HubSpot, Salesforce | Reads CRM records, like contacts, leads, and deals |
| Data warehouse | BigQuery, Snowflake | Runs the queries behind the metrics digest |

## Prompts to paste

### Answer policy questions in an intake channel

Other teams bring marketing their process questions, like whether the company can sponsor an event, who approves a use of the logo, and who owns customer stories. When the answers are written in the team's connected docs, Claude can answer each request in the thread where it was asked.

```text wrap theme={null}
@Claude a vendor asked us to sponsor their conference. What's our sponsorship policy, and which doc says so?
```

Asking for the doc keeps the answer checkable, since you can open what it read.

To answer requests as they arrive instead of prompting each time, give the channel a standing role:

```text wrap theme={null}
@Claude remember for this channel: when someone tags you on a request, answer it from the brand guidelines and the marketing process docs, name the doc you used, and route anything the docs don't cover to the right owner with a one-line summary.
```

"Remember for this channel" saves the role to [channel memory](/docs/claude-tag/users/memory), so it applies to everyone's threads, not just yours. [Triage requests](/docs/claude-tag/users/use-cases/triage-requests) adds a weekly rollup that also sweeps posts that never tagged Claude.

Some questions have no doc to cite, and a person on the team answers in the thread. When that answer will come up again, tell Claude to save it:

```text wrap theme={null}
@Claude remember for this channel: conference sponsorships are capped at $5,000, and the events lead approves each one.
```

The next person who asks gets the answer from channel memory instead of waiting for the team. When the policy changes, ask `@Claude what do you remember about this channel?` and tell it to update the entry.

### Recap a campaign channel and draft from it

During a launch, a campaign channel fills with decisions, status updates, and copy changes faster than anyone can read them all. Ask for a recap bounded by a time window, and when a thread settles what an announcement should say, ask for the draft in that thread.

```text wrap theme={null}
@Claude catch me up on this channel since Monday: what got decided, what's still open, and anything waiting on marketing.
```

The time window limits the recap to messages since Monday, so you can check it against the channel history.

```text wrap theme={null}
@Claude turn this thread into an announcement draft I can send to the customer list. Keep it under 200 words and match the messaging doc linked above.
```

Name the format, the length, and the source the draft should match. The same prompt shape produces a decision doc or a status memo; [Turn threads into docs and tickets](/docs/claude-tag/users/use-cases/create-artifacts) lists the variants.

### Check lead and campaign state in the CRM

A lead is a prospect record in a CRM like HubSpot or Salesforce, created when someone responds to a campaign. When the channel is debating whether a campaign's leads are moving, ask the question against those records.

```text wrap theme={null}
@Claude which leads from last month's webinar campaign still have no owner, and how long has each been waiting?
```

Asking how long each has waited tells you which lead to chase first.
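
To spot-check the reply against an export of the same records, the question reduces to a filter and a sort. This is a minimal sketch, not how Claude queries the CRM. The field names, lead IDs, dates, and the `unowned_by_wait` helper are hypothetical, and it assumes the wait is measured from the date the lead was created.

```python
from datetime import date

# Hypothetical CRM export: field names and values are illustrative only.
leads = [
    {"id": "lead-a", "campaign": "webinar", "owner": None, "created": date(2025, 6, 3)},
    {"id": "lead-b", "campaign": "webinar", "owner": "sam", "created": date(2025, 6, 10)},
    {"id": "lead-c", "campaign": "webinar", "owner": None, "created": date(2025, 6, 20)},
    {"id": "lead-d", "campaign": "newsletter", "owner": None, "created": date(2025, 6, 1)},
]


def unowned_by_wait(leads, campaign, today):
    """Return (lead id, days waiting) for unowned leads, longest wait first."""
    # Assumption: the wait starts on the lead's creation date.
    waiting = [
        (lead["id"], (today - lead["created"]).days)
        for lead in leads
        if lead["campaign"] == campaign and lead["owner"] is None
    ]
    return sorted(waiting, key=lambda pair: pair[1], reverse=True)


print(unowned_by_wait(leads, "webinar", date(2025, 7, 1)))
# [('lead-a', 28), ('lead-c', 11)]
```

Sorting by wait puts the lead to chase first at the top of the list.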

```text wrap theme={null}
@Claude compare the leads the June campaign created against the ones that reached a queue, and post which ones stalled and at what stage.
```

The reply lists the stalled records and the stage where each stopped. The [HubSpot connection](/docs/claude-tag/admins/connections/hubspot) is created with read scopes, so prompts that use it pull records without changing them. For account questions, pre-call briefs, and a pipeline digest, see [Pull deal and account state](/docs/claude-tag/users/use-cases/pull-deal-state).
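
The stalled-lead comparison can be read as a set difference grouped by stage. The sketch below assumes "stalled" means created but never queued. The stage names, lead IDs, and the `stalled_by_stage` helper are hypothetical, and your CRM's stages will differ.

```python
from collections import defaultdict

# Hypothetical data: each lead the campaign created, mapped to its current stage.
created = {"lead-a": "new", "lead-b": "scored", "lead-c": "routed", "lead-d": "new"}
# Hypothetical data: the leads that reached a queue.
queued = {"lead-c"}


def stalled_by_stage(created, queued):
    """Group leads that never reached a queue by the stage where they stopped."""
    by_stage = defaultdict(list)
    for lead_id, stage in created.items():
        # Assumption: any lead missing from the queued set counts as stalled.
        if lead_id not in queued:
            by_stage[stage].append(lead_id)
    return dict(by_stage)


print(stalled_by_stage(created, queued))
# {'new': ['lead-a', 'lead-d'], 'scored': ['lead-b']}
```

Grouping by stage makes it easier to see whether leads pile up at one step.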

### Schedule a weekly campaign metrics digest

When the team checks the same campaign numbers at the start of every week, schedule the post instead of asking each time. One message sets up the recurring report. The channel needs a data warehouse connection to run the queries behind it.

```text wrap theme={null}
@Claude every Monday at 9am Eastern, post last week's campaign metrics as a chart: signups by campaign, week-over-week change, and a two-line note on anything unusual.
```
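
To check the week-over-week figure in the digest, one common definition is the percent change from the prior week. This sketch assumes that definition. The campaign names, counts, and the `week_over_week` helper are hypothetical, not output from a real warehouse.

```python
# Hypothetical signup counts per campaign, for illustration only.
prior_week = {"webinar": 100, "newsletter": 60}
last_week = {"webinar": 120, "newsletter": 45, "launch": 30}


def week_over_week(last, prior):
    """Return percent change per campaign, or None when there is no baseline."""
    changes = {}
    for campaign in sorted(last.keys() | prior.keys()):
        now = last.get(campaign, 0)
        before = prior.get(campaign, 0)
        # Assumption: change = (last - prior) / prior, undefined when prior is 0.
        changes[campaign] = None if before == 0 else round(100 * (now - before) / before, 1)
    return changes


print(week_over_week(last_week, prior_week))
# {'launch': None, 'newsletter': -25.0, 'webinar': 20.0}
```

A campaign with no signups in the prior week has no percent change to report, so the sketch returns `None` rather than dividing by zero.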

Name the timezone in the message, since schedules run in UTC. To list or cancel scheduled work later, see [Manage standing work](/docs/claude-tag/users/proactivity#manage-standing-work).
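
A quick conversion shows why the timezone matters. This sketch uses fixed offsets for US Eastern standard time (UTC-5) and daylight time (UTC-4). The dates and the `clock_in` helper are hypothetical.

```python
from datetime import datetime, timedelta, timezone

EST = timezone(timedelta(hours=-5))  # US Eastern standard time
EDT = timezone(timedelta(hours=-4))  # US Eastern daylight time


def clock_in(moment, tz):
    """Format an aware datetime as HH:MM in the target timezone."""
    return moment.astimezone(tz).strftime("%H:%M")


# 9am Eastern on a winter Monday and a summer Monday, shown in UTC.
print(clock_in(datetime(2025, 1, 6, 9, 0, tzinfo=EST), timezone.utc))  # 14:00
print(clock_in(datetime(2025, 7, 7, 9, 0, tzinfo=EDT), timezone.utc))  # 13:00

# 9am UTC on the same Mondays, shown here in Eastern time.
print(clock_in(datetime(2025, 1, 6, 9, 0, tzinfo=timezone.utc), EST))  # 04:00
print(clock_in(datetime(2025, 7, 7, 9, 0, tzinfo=timezone.utc), EDT))  # 05:00
```

9am UTC falls four or five hours earlier than 9am Eastern.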

### Save brand voice rules to channel memory

Claude follows the tone and terminology rules saved to a channel's memory, so a rule saved once applies to every later draft in that channel.

```text wrap theme={null}
@Claude remember for this channel: headlines use sentence case, "sign up" is the verb and "signup" is the noun, and the product is never called a platform.
```

Keep saved entries short, since long entries crowd out everything else. For a full style guide, link the document in the channel or store it in a connected tool Claude can read, instead of re-describing its contents in memory. [What Claude Tag remembers](/docs/claude-tag/users/memory) covers how to check and correct what's saved.
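
Short, concrete rules are also easy to spot-check in a draft. The sketch below applies the three example rules as rough text heuristics, and it is not how Claude applies channel memory. The proper-noun list, the verb patterns, and the `check_headline` helper are hypothetical.

```python
import re

# Hypothetical allowlist of words that stay capitalized in sentence case.
PROPER_NOUNS = {"Slack", "HubSpot"}


def check_headline(headline):
    """Return a list of likely brand voice problems in one headline."""
    problems = []
    # Sentence case: flag capitalized words after the first, unless allowlisted.
    for word in headline.split()[1:]:
        bare = word.strip(".,:;!?")
        if bare[:1].isupper() and bare not in PROPER_NOUNS:
            problems.append(f"not sentence case: {bare}")
    # Assumption: "signup" right after these words is being used as a verb.
    if re.search(r"\b(to|can|please)\s+signup\b", headline, re.IGNORECASE):
        problems.append('use "sign up" as the verb')
    # Flags every use of the word, even when it isn't describing the product.
    if re.search(r"\bplatforms?\b", headline, re.IGNORECASE):
        problems.append('avoid "platform"')
    return problems


print(check_headline("How to signup for our Platform"))
# ['not sentence case: Platform', 'use "sign up" as the verb', 'avoid "platform"']
print(check_headline("Sign up for the Slack webinar"))
# []
```

The heuristics miss cases a person would catch, so treat an empty list as a first pass rather than approval.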

## Related resources

- [Pull deal and account state](/docs/claude-tag/users/use-cases/pull-deal-state): the full set of go-to-market prompts
- [Set up routines](/docs/claude-tag/users/proactivity): how the scheduled digest runs, and more recipes