# Pull deal and account state
Source: https://claude.com/docs/claude-tag/users/use-cases/pull-deal-state

Claude Tag pulls account and deal state into the Slack channel. This page covers in-thread account answers, pre-call briefs, and a scheduled weekly pipeline digest.

## How deal-state prompts work

This page is for sales and customer-success teams. A deal (also called an opportunity) is a potential sale tracked in a CRM like Salesforce or HubSpot; an account is a customer record. These prompts pull the current state of deals and accounts into the Slack channel where the team discusses them.

Each prompt below is a Slack message. Paste it in the account or deal channel. Claude pulls from the connected CRM and the channel discussion, then posts its progress and the result in that message's thread. Each section below names what its prompt returns, such as one account's state, a pre-call brief, or a scheduled pipeline digest.

## Check the channel's connections

The channel needs the connection below. Ask `@Claude what can you access from this channel?` to confirm it is there; if it is missing, an admin can [add a connection](/docs/claude-tag/admins/add-connections).

| Connection | Examples | Why it matters here |
| :- | :- | :- |
| Go-to-market | Salesforce, HubSpot, Gong | Required. Pulls account and deal records |

## Prompts to paste

### Check one account's state

The reply lists last activity, open items, and who owns the next step for the named account.

```text wrap theme={null}
@Claude what's the state of the Acme renewal? Last activity, open items, and who owns the next step.
```

### Find stalled deals

The reply lists deals stuck at the named stage and how long each has been there.

```text wrap theme={null}
@Claude which deals are stuck in stage 3, and how long has each been there?
```
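
To show what "how long" measures, here is a minimal sketch that assumes age is the number of days since the deal entered its current stage. It is not how Claude or any CRM computes the figure: the `Deal` record, its field names, the `aging_in_stage` helper, and the sample deals are all hypothetical.

```python
from dataclasses import dataclass
from datetime import date


@dataclass
class Deal:
    """Hypothetical deal record; these fields are assumptions, not a CRM schema."""

    name: str
    stage: int
    entered_stage: date  # assumed: the day the deal entered its current stage


def aging_in_stage(deals, stage, today):
    """Hypothetical helper: (name, days in stage) pairs, longest wait first."""
    rows = [
        (deal.name, (today - deal.entered_stage).days)
        for deal in deals
        if deal.stage == stage
    ]
    return sorted(rows, key=lambda row: row[1], reverse=True)


# Made-up sample deals for illustration only.
deals = [
    Deal("Deal A", 3, date(2025, 3, 3)),
    Deal("Deal B", 3, date(2025, 1, 20)),
    Deal("Deal C", 2, date(2025, 2, 10)),  # different stage, so it is left out
]

for name, days in aging_in_stage(deals, stage=3, today=date(2025, 3, 10)):
    print(f"{name}: {days} days in stage 3")
# Deal B: 49 days in stage 3
# Deal A: 7 days in stage 3
```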

"How long has each been there" is the actionable half. Aging tells you which deal to work first.

### Get a pre-call brief

The brief pairs what's recorded in the CRM with what the team discussed in the channel.

```text wrap theme={null}
@Claude brief me on Initech before my 2pm: account history, recent activity, and anything discussed in this channel lately.
```
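
One way to picture that pairing is the minimal sketch below, which splits CRM activity into history and recent items, then interleaves the recent items with channel messages that mention the account. It is an illustration, not how Claude builds the brief: the `build_brief` helper, the 14-day reading of "lately", the name matching, and the sample entries are all assumptions.

```python
from datetime import date, timedelta


def build_brief(account, crm_activity, messages, today, lookback_days=14):
    """Hypothetical helper; both inputs are lists of (date, text) pairs."""
    # Assumption: "recent" and "lately" mean the last `lookback_days` days.
    cutoff = today - timedelta(days=lookback_days)

    history = sorted(entry for entry in crm_activity if entry[0] < cutoff)

    recent = [(day, "CRM", text) for day, text in crm_activity if day >= cutoff]
    # Assumption: a message is relevant if it contains the account name.
    recent += [
        (day, "channel", text)
        for day, text in messages
        if day >= cutoff and account.lower() in text.lower()
    ]
    recent.sort(key=lambda event: event[0])  # oldest first, both sources mixed

    return {"history": history, "recent": recent}


# Made-up sample entries for illustration only.
crm_activity = [
    (date(2025, 1, 15), "Contract signed"),
    (date(2025, 3, 4), "Pricing call logged"),
]
messages = [
    (date(2025, 2, 1), "Initech kickoff notes"),  # older than the cutoff
    (date(2025, 3, 6), "Initech asked about seat counts"),
    (date(2025, 3, 7), "Acme sent redlines"),  # different account
]

brief = build_brief("Initech", crm_activity, messages, today=date(2025, 3, 10))
for day, source, text in brief["recent"]:
    print(f"{day} [{source}] {text}")
# 2025-03-04 [CRM] Pricing call logged
# 2025-03-06 [channel] Initech asked about seat counts
```

Tagging each item with its source keeps CRM records distinct from remarks made in the channel.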

### Schedule a weekly digest

One message sets up a standing digest posted to the team channel every Monday.

```text wrap theme={null}
@Claude every Monday at 9am, post a pipeline digest: deals that moved stage last week, deals stalled more than two weeks, and renewals due in the next 30 days.
```

The prompt's three items cover what moved, what's stuck, and what's coming due, so the digest reads the same way every Monday. To list or cancel scheduled work later, see [Manage standing work](/docs/claude-tag/users/proactivity#manage-standing-work).
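
The digest's three filters can be sketched as date-window checks. This is a minimal sketch, assuming "last week" means the seven days before the digest runs and "stalled" means no stage change in more than 14 days. The `PipelineDeal` record, its fields, the `build_digest` helper, and the sample deals are hypothetical, not Claude's implementation or a CRM schema.

```python
from dataclasses import dataclass
from datetime import date, timedelta
from typing import Optional


@dataclass
class PipelineDeal:
    """Hypothetical record; these fields are assumptions, not a CRM schema."""

    name: str
    last_stage_change: date
    renewal_date: Optional[date] = None  # None when no renewal is tracked


def build_digest(deals, today):
    """Hypothetical helper: group deal names into the three digest sections."""
    week_start = today - timedelta(days=7)  # assumed meaning of "last week"
    renewal_end = today + timedelta(days=30)
    return {
        "moved": [
            d.name for d in deals if week_start <= d.last_stage_change < today
        ],
        # Assumption: stalled means more than 14 days without a stage change.
        "stalled": [
            d.name for d in deals if (today - d.last_stage_change).days > 14
        ],
        "renewals": [
            d.name
            for d in deals
            if d.renewal_date is not None and today <= d.renewal_date <= renewal_end
        ],
    }


# Made-up sample deals for illustration only; 2025-03-10 is a Monday.
pipeline = [
    PipelineDeal("Deal A", date(2025, 3, 5)),
    PipelineDeal("Deal B", date(2025, 1, 20), date(2025, 4, 1)),
    PipelineDeal("Deal C", date(2025, 2, 28), date(2025, 5, 30)),
]

digest = build_digest(pipeline, today=date(2025, 3, 10))
print(digest)
# {'moved': ['Deal A'], 'stalled': ['Deal B'], 'renewals': ['Deal B']}
```

Under these assumptions, a deal can appear in two sections (Deal B is both stalled and up for renewal) or in none (Deal C last moved 10 days ago and renews outside the 30-day window). Adjust the windows in the prompt if you want those in-between deals listed.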

## Related resources

- [Answer data questions](/docs/claude-tag/users/use-cases/answer-data-questions): When the question is metrics, not accounts
- [Set up routines](/docs/claude-tag/users/proactivity): Scheduled digests