# Review documents against a checklist
Source: https://claude.com/docs/claude-tag/users/use-cases/review-documents

Claude Tag reviews documents in a connected tool against a checklist or policy and posts findings in the thread. This page covers single-document checks, batch reviews, filing lists, comparisons with past reviews, and a scheduled weekly sweep.

## How document-review prompts work

Each prompt below is a Slack message. Paste it in the channel where the review belongs. Claude reads the documents and the criteria from the connected tool, then posts its progress and findings in that message's thread. The criteria can be whatever your team already uses, like a checklist, a policy document, or a filing list.

Read the findings before you act on them, and read more closely when more is at stake. If a finding needs checking, ask Claude to show its work in the same thread.

## Check the channel's connections

Make sure the channel has the connection below. To find out, ask `@Claude what can you access from this channel?`. If the connection is missing, an admin can [add it](/docs/claude-tag/admins/add-connections).

| Connection | Examples | Why it matters here |
| :- | :- | :- |
| Knowledge and docs | Google Drive, Notion, Confluence | Required. Claude reads the documents under review, and the checklist or policy they're checked against, from these tools |

Claude can reach only what the connected account can see in that tool. If a document is missing from a review, ask an admin to [share it with the connected account](/docs/claude-tag/admins/add-connections#limit-access-to-specific-resources).

## Prompts to paste

### Review one document against a checklist

A draft is ready to go out, and it has to pass the team's checklist first. Name the document and the checklist in the channel where the review is happening.

```text wrap theme={null}
@Claude review the launch announcement doc against the review checklist, and post one finding per item: met, not met, or unclear, plus the section you based each call on.
```

Asking for the section keeps each finding checkable, since you can open the passage Claude based it on.
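
To make "checkable" concrete, here is a minimal sketch of the finding format the prompt asks for, assuming you copy the findings out of the thread by hand. The three verdicts come from the prompt; `Finding`, `uncheckable`, and the sample items are hypothetical and aren't part of Claude Tag.

```python
from dataclasses import dataclass

# The three verdicts named in the prompt.
VERDICTS = {"met", "not met", "unclear"}


@dataclass(frozen=True)
class Finding:  # Hypothetical record: one per checklist item.
    item: str
    verdict: str
    section: str  # The section the call was based on.


def uncheckable(findings: list[Finding]) -> list[str]:
    """Return items with an unexpected verdict or no cited section."""
    return [
        f.item
        for f in findings
        if f.verdict not in VERDICTS or not f.section.strip()
    ]


# Hypothetical sample findings.
findings = [
    Finding("Launch date stated", "met", "Overview"),
    Finding("Pricing confirmed", "unclear", "Plans"),
    Finding("Legal sign-off noted", "not met", ""),
]
print(uncheckable(findings))  # ['Legal sign-off noted']
```

Any item this flags is one to ask Claude about in the thread before you act on it.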

### Review a batch against a policy

A quarter's worth of vendor documents landed in one folder, and each needs the same check. Name the folder and the policy.

```text wrap theme={null}
@Claude go through each document in the vendor-docs folder and check it against the data-handling policy. Post a table with one row per document: what it covers, what's missing, and anything unclear.
```

One row per document bounds the work and gives you a simple check: the table should have as many rows as the folder has documents.
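
For a large batch, you could compare the table against the folder listing. This is a minimal sketch, assuming you have both as lists of file names; `coverage_gaps` and the file names are hypothetical.

```python
from collections import Counter


def coverage_gaps(
    folder_docs: list[str], table_rows: list[str]
) -> tuple[list[str], list[str]]:
    """Hypothetical helper: return (documents with no row, documents with several rows)."""
    counts = Counter(table_rows)
    missing = sorted(set(folder_docs) - set(counts))
    repeated = sorted(name for name, n in counts.items() if n > 1)
    return missing, repeated


# Hypothetical file names.
folder = ["vendor-a.pdf", "vendor-b.pdf", "vendor-c.pdf"]
rows = ["vendor-a.pdf", "vendor-b.pdf", "vendor-b.pdf"]
print(coverage_gaps(folder, rows))  # (['vendor-c.pdf'], ['vendor-b.pdf'])
```

A document with no row may be one the connected account can't see, so check its sharing settings first.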

### Work through a filing list

Your team keeps a list of filings to check, and each item needs a verdict by the end of the week. Point Claude at the list and where the filings live.

```text wrap theme={null}
@Claude work through this week's filing list in the shared folder. For each item, find the matching filing, check it against the list's criteria, and post its status and what's missing.
```

Naming both the list and the folder scopes the search to the documents that matter.
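
The per-item steps in the prompt (find the filing, check it, report status and gaps) can be sketched as a loop. This illustrates the request, not how Claude carries it out. It assumes each item matches a filing by name and reduces criteria to sets of required parts; `check_filings`, the status labels, and the sample data are hypothetical.

```python
def check_filings(
    filing_list: dict[str, set[str]], folder: dict[str, set[str]]
) -> dict[str, tuple[str, list[str]]]:
    """Hypothetical helper: map each list item to (status, missing parts)."""
    results = {}
    for item, required in filing_list.items():
        present = folder.get(item)  # Assumption: filings match items by name.
        if present is None:
            results[item] = ("no filing found", sorted(required))
            continue
        missing = sorted(required - present)
        results[item] = ("incomplete" if missing else "complete", missing)
    return results


# Hypothetical data: item -> required parts, and filing -> parts it contains.
filing_list = {
    "filing-1": {"signature", "date"},
    "filing-2": {"signature", "date"},
    "filing-3": {"signature"},
}
folder = {"filing-1": {"signature", "date"}, "filing-2": {"date"}}

for item, (status, missing) in check_filings(filing_list, folder).items():
    print(item, status, missing)
# filing-1 complete []
# filing-2 incomplete ['signature']
# filing-3 no filing found ['signature']
```

Looping over the list rather than the folder gives every item a verdict, including items with no filing.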

### Compare with the last review

A revised draft is in, and you need to know whether it fixes what the last review flagged.

```text wrap theme={null}
@Claude review the updated vendor agreement against the checklist, then compare with what the review in this channel found last month and post what changed.
```

Name the timeframe. Claude looks back by listing this channel's earlier sessions and reading them, so the timeframe points it at the review you mean.
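
One way to read "what changed" is an item-by-item diff of the two reviews. This is a minimal sketch of that idea, assuming each review is a mapping from checklist item to verdict; `changed_findings` and the sample items are hypothetical, and Claude may present the comparison differently.

```python
from typing import Optional


def changed_findings(
    previous: dict[str, str], current: dict[str, str]
) -> dict[str, tuple[Optional[str], Optional[str]]]:
    """Hypothetical helper: map each changed item to (old verdict, new verdict).

    None means the item was absent from that review.
    """
    items = sorted(set(previous) | set(current))
    return {
        item: (previous.get(item), current.get(item))
        for item in items
        if previous.get(item) != current.get(item)
    }


# Hypothetical findings from two reviews of the same agreement.
last_month = {"retention": "not met", "encryption": "met", "audit": "unclear"}
today = {"retention": "met", "encryption": "met", "audit": "not met"}

for item, (old, new) in changed_findings(last_month, today).items():
    print(f"{item}: {old} -> {new}")
# audit: unclear -> not met
# retention: not met -> met
```

Unchanged items drop out of a diff, so an item that's still not met in both reviews shows up only in the full findings.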

### Schedule a recurring review

New documents arrive every week, and the same check applies to each. Schedule the review instead of asking each time.

```text wrap theme={null}
@Claude every Monday at 9am Pacific, check the shared folder for documents added in the past week, review each against the review checklist, and post the findings here.
```

Include the timezone in the message, since schedules run in UTC. To list or cancel scheduled work later, see [Manage standing work](/docs/claude-tag/users/proactivity#manage-standing-work).
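
A short sketch shows how far Pacific time sits from UTC. It covers only the offset arithmetic, not how the scheduler handles it. The two Mondays are arbitrary example dates, and fixed offsets stand in for a timezone database.

```python
from datetime import datetime, timedelta, timezone

# Fixed offsets for Pacific Standard Time and Pacific Daylight Time.
PST = timezone(timedelta(hours=-8), "PST")
PDT = timezone(timedelta(hours=-7), "PDT")

# 9am Pacific on two example Mondays, converted to UTC.
winter = datetime(2025, 1, 6, 9, 0, tzinfo=PST).astimezone(timezone.utc)
summer = datetime(2025, 7, 7, 9, 0, tzinfo=PDT).astimezone(timezone.utc)
print(winter.strftime("%H:%M"))  # 17:00
print(summer.strftime("%H:%M"))  # 16:00
```

With a bare "9am" and no timezone in your message, Claude uses the timezone on your Slack profile.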

Keep the checklist as a document Claude can read, in the connected tool or linked in the channel, rather than re-describing its contents in [channel memory](/docs/claude-tag/users/memory).

## Related resources

- [Find answers in your docs](/docs/claude-tag/users/use-cases/find-answers): The same connections pointed at a single question
- [Set up routines](/docs/claude-tag/users/proactivity): How the recurring review runs on a schedule