# Track projects and chase approvals
Source: https://claude.com/docs/claude-tag/users/use-cases/track-projects

Claude Tag posts project digests no one has to compile. Get standing status updates, plus follow-ups that track contracts, design reviews, and pull requests until they close.

## How project-tracking prompts work

This page is for anyone running a project from a Slack channel: pulling status, chasing approvals, and posting digests so the team doesn't have to ask.

Each prompt below is a Slack message. Paste it in the project channel, and Claude reads the channel history and any connected trackers, then posts its progress and the result in that thread. What you get depends on the prompt, and each section below names its result: a one-time status digest, a scheduled daily digest, or a follow-up that runs until an approval lands.

## Check the channel's connections

Check which of the connections below the channel has by asking `@Claude what can you access from this channel?`. If one is missing, an admin can [add a connection](/docs/claude-tag/admins/add-connections).

| Connection | Examples | Why it matters here |
| :- | :- | :- |
| Issue tracking | Linear, Jira, Asana | Optional. Adds tracker state to digests; without it, digests draw from channel history only |
| Code | GitHub | Optional. Checks PR and review state |

## Prompts to paste

### Get a one-time status update

Ask in the project channel. The reply pulls status scattered across days of channel messages into one digest.

```text wrap theme={null}
@Claude where are we on the migration? What's blocked and on whom?
```

The digest comes back in the thread with what moved, what's blocked, and on whom, built from channel history plus any connected trackers.
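To picture the shape of that digest, here is a minimal sketch, assuming status has already been extracted into simple records. The `Item` type, `status_digest`, the sample data, and the rule that tracker state overrides a channel mention of the same item are all hypothetical; this is not how Claude builds the reply.

```python
from collections import defaultdict
from dataclasses import dataclass
from typing import Optional


@dataclass
class Item:  # hypothetical record for one piece of project work
    title: str
    moved: bool
    blocked_on: Optional[str] = None  # who the item is waiting on, if anyone


def status_digest(channel_items, tracker_items=()):
    """Hypothetical helper: list what moved and group blockers by owner."""
    merged = {item.title: item for item in channel_items}
    # Assumption: tracker state replaces a channel mention with the same title.
    merged.update({item.title: item for item in tracker_items})

    blocked = defaultdict(list)
    for item in merged.values():
        if item.blocked_on:
            blocked[item.blocked_on].append(item.title)
    moved = [item.title for item in merged.values() if item.moved]
    return {"moved": moved, "blocked": dict(blocked)}


# Sample data, invented for illustration.
channel = [Item("Schema change", True), Item("Backfill job", False, "data team")]
tracker = [Item("Cutover plan", False, "data team")]
print(status_digest(channel, tracker))
```

Leaving out `tracker_items` mirrors a channel with no issue tracker connected: the digest keeps its shape but covers only what the channel mentioned.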

### Schedule a daily project digest

One message sets up a digest that posts every weekday.

```text wrap theme={null}
@Claude every weekday at 5pm, post a project digest: what moved today, what's blocked, and what hasn't been touched in three days.
```

Name the format in the prompt, like the three sections here, so every digest comes back in the same readable shape. "Hasn't been touched in three days" sets a numeric threshold, so stalled work surfaces on its own instead of depending on someone's sense of what counts as stale. To list or cancel scheduled work later, see [Manage standing work](/docs/claude-tag/users/proactivity#manage-standing-work).
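The sketch below shows how the three named sections and the three-day threshold reduce to rules anyone can check. It assumes "three days" means calendar days; `Task`, `daily_digest`, and the sample tasks are hypothetical and illustrate the prompt's logic, not Claude's internals.

```python
from dataclasses import dataclass
from datetime import date


@dataclass
class Task:  # hypothetical record for one tracked task
    title: str
    last_touched: date
    blocked: bool = False


def daily_digest(tasks, today, stale_days=3):
    """Hypothetical helper: sort tasks into the prompt's three sections."""
    return {
        "Moved today": [t.title for t in tasks if t.last_touched == today],
        "Blocked": [t.title for t in tasks if t.blocked],
        # Assumption: staleness is counted in calendar days, weekends included.
        "Untouched": [
            t.title for t in tasks if (today - t.last_touched).days >= stale_days
        ],
    }


# Sample data, invented for illustration. 2025-06-09 is a Monday.
tasks = [
    Task("Write runbook", date(2025, 6, 9)),
    Task("Vendor contract", date(2025, 6, 6), blocked=True),
]
for section, titles in daily_digest(tasks, date(2025, 6, 9)).items():
    print(f"{section}: {', '.join(titles) or 'none'}")
```

Under the calendar-day reading, a task last touched on Friday already counts as stale on Monday. If that is too eager for your team, write "three weekdays" in the prompt.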

### Chase an approval

A contract sits with legal, a design review has no comments, a pull request waits on a reviewer. Claude can follow any of these until it closes, nudging when the review stalls and posting when the state changes.

```text wrap theme={null}
@Claude every weekday, check the design review discussed in this thread. If it's gone two weekdays with no reviewer reply, nudge them here; when an approval lands, post that it's done. Done means approved, not just commented on.
```

Define what "done" includes, as this prompt does with "approved, not just commented on"; see [the babysit caution](/docs/claude-tag/users/good-habits#give-every-task-a-definition-of-done).
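The prompt amounts to one decision per weekday check, sketched below. It assumes the two-weekday clock starts at the last reviewer reply (or at the request, if there is none) and ignores holidays. `weekdays_since`, `next_action`, and the action labels are hypothetical names, not part of Claude Tag.

```python
from datetime import date, timedelta


def weekdays_since(start, today):
    """Count Monday-to-Friday dates after `start`, up to and including `today`."""
    days = (start + timedelta(days=n) for n in range(1, (today - start).days + 1))
    return sum(1 for d in days if d.weekday() < 5)  # assumption: no holidays


def next_action(approved, last_reply, today, quiet_weekdays=2):
    """Hypothetical helper: choose what one scheduled check should do."""
    if approved:  # only an approval ends the follow-up
        return "post done"
    if weekdays_since(last_reply, today) >= quiet_weekdays:
        return "nudge"
    return "wait"


friday = date(2025, 6, 6)  # sample date of the last reviewer reply
print(next_action(False, friday, date(2025, 6, 9)))   # Monday: prints "wait"
print(next_action(False, friday, date(2025, 6, 10)))  # Tuesday: prints "nudge"
print(next_action(True, friday, date(2025, 6, 10)))   # prints "post done"
```

In this reading, a comment moves `last_reply` forward and delays the next nudge, but it never ends the follow-up.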

Code approvals need the code connection. Scheduled follow-ups on repositories use that same GitHub connection, with nothing extra to set up.
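For a pull request, "approved, not just commented on" can be read from review state. A minimal sketch, assuming reviews shaped like GitHub's REST pull request review objects (`user.login` and `state`) in chronological order. The `is_approved` helper, its rule, and the sample reviews are hypothetical, and the page does not say Claude evaluates approvals this way.

```python
def is_approved(reviews):
    """Hypothetical rule: at least one approval and no open change request."""
    verdicts = {}
    for review in reviews:  # assumption: oldest review first
        # Other states, such as COMMENTED, leave a reviewer's verdict unchanged.
        if review["state"] in ("APPROVED", "CHANGES_REQUESTED"):
            verdicts[review["user"]["login"]] = review["state"]
    states = set(verdicts.values())
    return "APPROVED" in states and "CHANGES_REQUESTED" not in states


# Sample reviews, invented for illustration.
reviews = [
    {"user": {"login": "reviewer-a"}, "state": "CHANGES_REQUESTED"},
    {"user": {"login": "reviewer-b"}, "state": "COMMENTED"},
]
print(is_approved(reviews))  # prints False

reviews.append({"user": {"login": "reviewer-a"}, "state": "APPROVED"})
print(is_approved(reviews))  # prints True
```

If your repository needs more than one approval before a merge, state that number in the prompt's definition of done.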

## Related resources

> [Set up routines](/docs/claude-tag/users/proactivity)
>
> Schedules and event triggers

> [Good habits](/docs/claude-tag/users/good-habits)
>
> Definitions of done that close threads