# Triage requests
Source: https://claude.com/docs/claude-tag/users/use-cases/triage-requests

Two setup messages let Claude Tag triage a Slack request channel. This page covers in-thread answers, duplicate flags, owner routing, weekly theme rollups, optional ticket filing, and runbooks of standing answers.

## How triage prompts work

This page is for any team with an intake channel, like #ask-it, #design-requests, or #legal-help, where people post questions and someone has to route or answer each one.

The two prompts below are Slack messages you paste in the request channel, in order. Together they set up a standing role: when someone tags `@Claude` on a request, Claude replies in-thread, answering what it can, flagging duplicates, and routing the rest. The weekly rollup lands as a top-level post in the same channel and picks up any request that wasn't tagged.

## Check the channel's connections

Triage works without a connection, and the connections below add optional capabilities. Ask `@Claude what can you access from this channel?` to see which ones the channel has; an admin can [add a connection](/docs/claude-tag/admins/add-connections) that is missing.

| Connection | Examples | Why it matters here |
| :- | :- | :- |
| None | Not applicable | Triage works on Slack content alone |
| Knowledge and docs | Google Drive, Notion | Optional. Reads a [runbook](#give-claude-a-runbook-of-standing-answers) or past decisions the team keeps in a doc |
| Issue tracking | Linear, Jira | Optional. Files routed items as tickets |
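
With an issue tracker connected, one way to get routed items filed is to add ticket filing to the channel's standing role. The message here is a minimal sketch: the wording is illustrative, and the project in angle brackets is a placeholder for your own.

```text wrap theme={null}
@Claude remember for this channel: when you route a request to an owner, also file it as a ticket in <your team's intake project>, with the one-line summary as the title and a link back to the Slack thread. For a duplicate, link the existing ticket instead of filing a new one.
```

Naming the duplicate case is meant to keep repeat reports from turning into repeat tickets.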

## Prompts to paste

If Claude isn't in the channel yet, add it with `/invite @Claude`. Then post these two messages to set up triage.

**1. Give the channel a standing role**

```text wrap theme={null}
@Claude remember for this channel: when someone tags you on a request, check whether it duplicates something already reported, answer it directly if the answer exists, and otherwise route it to the right owner with a one-line summary. Track recurring themes.
```

"Remember for this channel" saves the role to [channel memory](/docs/claude-tag/users/memory), so it applies to everyone's threads, not just yours. Tell requesters to include `@Claude` when they post; pin the convention or add it to the channel topic.
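
A pinned message or channel topic only needs to state the convention. One possible wording, where the one-request-per-post rule is an assumption you can drop if it doesn't suit your team:

```text wrap theme={null}
Have a request? Post it here and include @Claude. One request per post, with follow-ups in the thread.
```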

**2. Add a weekly rollup so nothing is missed**

```text wrap theme={null}
@Claude every Friday at 3pm, post a summary of this week's requests: how many, top themes, and anything still unrouted, including posts that didn't tag you.
```

"Including posts that didn't tag you" turns the recap into a sweep, so requests that arrived without a mention are still caught. To list or cancel scheduled work later, see [Manage standing work](/docs/claude-tag/users/proactivity#manage-standing-work).

Answers draw on what the channel has already settled: its [memory](/docs/claude-tag/users/memory) and its own past threads. Routing gets more accurate as corrections land in channel memory.
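
A routing correction can use the same "remember for this channel" phrasing as the standing role, so it applies to later requests and not only the thread where the mistake happened. A minimal sketch, where everything in angle brackets is a placeholder for your own request type and handles:

```text wrap theme={null}
@Claude remember for this channel: route <type of request> to <the correct owner's handle>, not <the owner you picked>.
```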

## Hand a request to the team that owns it

When a request belongs to another team, post the fork command inside the request's thread to hand it to that team's channel. Claude starts a new thread there with the request as background and leaves a link in the original thread, so the requester can follow the work without being asked for the details again.

```text wrap theme={null}
@Claude !fork #payments-eng take this request: the reporter needs refunds on partial orders, and their screenshots and the duplicate check are in the linked thread.
```

The channel you name must be public, with both you and Claude in it. See [Fork a thread](/docs/claude-tag/users/commands#fork-a-thread) for the other rules.

## Give Claude a runbook of standing answers

When people keep posting the same questions in a channel, give Claude the team's settled answers instead of leaving it to derive an answer from the channel's history each time. A runbook is the team's own document of those answers, kept in whatever form the team already uses, such as a Google Doc. It can say which requests have a standard answer, which route to an owner, and which the team answers itself.

To have Claude answer from the runbook, put the standing guidance in the **Channel instructions** field on the channel's [Configure page](/docs/claude-tag/users/good-habits#configure-claude-for-a-channel). The field needs no connection, and a short runbook can go in it whole. Claude [reads a channel's untagged messages and replies to some of them on its own](/docs/claude-tag/users/when-claude-responds), so name the cases to leave alone as explicitly as the answers.
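
A short runbook in that field might look like the sketch here. It assumes an IT help channel; the topics, the headings, and everything in angle brackets are hypothetical, so replace them with your team's own.

```text wrap theme={null}
Standard answers (reply in the thread):
- Password resets: send people to <link to your self-service reset page>.
- Guest Wi-Fi: share <link to your guest network instructions>.

Route to an owner (mention them with a one-line summary):
- Laptop and hardware requests: <hardware owner's handle>.
- Software licenses: <licensing owner's handle>.

Leave alone (don't reply; the team answers these itself):
- Suspected security incidents.
- Announcements and status updates posted by the team.
```

The three groups mirror what a runbook can say: which requests have a standard answer, which route to an owner, and which the team answers itself.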

Claude can read a runbook kept as a document when an admin has [connected the app that holds it](/docs/claude-tag/admins/add-connections) and the connection's account can see the document. The instruction then points at the document:

```text wrap theme={null}
Answer requests in this channel from the team's triage runbook: <link to the runbook doc>. Read it before answering. If a request isn't covered there, mention <your on-call person's handle> so they can pick it up.
```

The team keeps editing the document where it already lives, and the instruction reaches every new session in the channel.

A team that wants each change reviewed as a pull request can keep its runbook as a skill in a [skills repository](/docs/claude-tag/admins/skills-repo), a git repository an Owner registers and attaches to the channel. A merged pull request syncs the update to your organization automatically, and anyone in the channel can ask Claude to draft that pull request.
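
A request for that pull request could read like this sketch, assuming the runbook skill already exists in the attached repository. The skill name, request type, and new answer in angle brackets are placeholders.

```text wrap theme={null}
@Claude draft a pull request in our skills repository that updates <name of the triage runbook skill>: change the standard answer for <type of request> to <the new answer>, and leave the other entries unchanged.
```

Limiting the request to one entry keeps the diff small for whoever reviews it.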

When an answer changes, update the runbook where it lives: edit the document, edit and save the **Channel instructions** field, or merge a pull request in the repository. However you ship the update, check the changed answer in a fresh thread, because a thread already underway keeps the instructions and skills it started with.
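
One way to run that check is to post a new top-level message that asks the question the way a requester would. The wording here is illustrative, and the text in angle brackets is a placeholder.

```text wrap theme={null}
@Claude test request, no ticket needed: <a question whose answer you just changed>. Tell me which runbook entry you answered from.
```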

## Related resources

> [Set up routines](/docs/claude-tag/users/proactivity)
>
> How the weekly rollup runs on a schedule

> [What Claude Tag remembers](/docs/claude-tag/users/memory)
>
> How the standing role persists and improves