# Watch monitors and alerts
Source: https://claude.com/docs/claude-tag/users/use-cases/watch-monitors

Claude Tag watches dashboards and alert channels so you see one line per issue. This page covers scheduled checks, alert investigations that start before anyone asks, and the prompts that set up both.

## How monitor-watch prompts work

This page is for operations and on-call teams. A monitor is an automated check in a tool like Datadog or PagerDuty that fires an alert when a metric crosses a threshold. These prompts have Claude check those dashboards or investigate alerts as they arrive.
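
As a rough picture of what "crosses a threshold" means, here is a minimal sketch, assuming a monitor that fires once each time the metric moves above a fixed value. The `crossings` function, the sample values, and the threshold are hypothetical; real monitors typically add their own evaluation windows and recovery rules.

```python
def crossings(samples: list[float], threshold: float) -> list[int]:
    """Return the indexes where the metric rises above the threshold."""
    fired = []
    above = False  # Assumption: the metric starts out healthy.
    for i, value in enumerate(samples):
        now_above = value > threshold
        # Fire on the transition only, not on every sample that stays high.
        if now_above and not above:
            fired.append(i)
        above = now_above
    return fired


# Hypothetical error-rate samples, in percent.
error_rate = [0.4, 0.6, 1.8, 2.1, 0.7, 1.5]
print(crossings(error_rate, threshold=1.0))  # [2, 5]
```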

Each prompt below is a Slack message. Paste it in the channel that receives the alerts. Claude checks the connected dashboards or investigates the alert, then posts its progress and findings in that thread. Each prompt names what comes back: a scheduled one-line-per-service check, a diagnosis of a single alert, or a standing watch that posts only changes.

## Check the channel's connections

Confirm that the channel has the connection below by asking `@Claude what can you access from this channel?`. If it's missing, an admin can [add a connection](/docs/claude-tag/admins/add-connections).

| Connection | Examples | Why it matters here |
| :- | :- | :- |
| Monitoring | Datadog, Sentry, PagerDuty | Required. Reads dashboards and alert state |

## Prompts to paste

### Schedule a recurring dashboard check

One message sets up a standing check that posts every morning, one line per service.

```text wrap theme={null}
@Claude every morning at 7, check the service dashboards and post one line per service: green, or what's off and since when.
```

Name the output format in the schedule, like "one line per service" above, so every post reads the same way. To list or cancel scheduled work later, see [Manage standing work](/docs/claude-tag/users/proactivity#manage-standing-work).
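
To make the requested format concrete, here is a minimal sketch of the "one line per service" rule. It illustrates the shape of the post, not how Claude builds it. The `ServiceState` type, the service names, and the exact wording are assumptions.

```python
from dataclasses import dataclass
from typing import Optional


@dataclass
class ServiceState:
    """Hypothetical summary of one service's dashboard."""
    name: str
    problem: Optional[str] = None  # None means the service is healthy.
    since: Optional[str] = None    # When the problem started, if known.


def status_line(state: ServiceState) -> str:
    """Return "green", or what's off and since when."""
    if state.problem is None:
        return f"{state.name}: green"
    return f"{state.name}: {state.problem} since {state.since or 'unknown'}"


# Hypothetical services and states.
services = [
    ServiceState("api"),
    ServiceState("checkout", "p95 latency above target", "05:40"),
]
report = "\n".join(status_line(s) for s in services)
print(report)
# api: green
# checkout: p95 latency above target since 05:40
```

A fixed shape like this lets a reader skip the green lines and stop only at the ones that differ.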

### Investigate a single alert

Reply in the thread the alert landed in for a first pass at diagnosis. The prompt names what diagnosis means here and where to put the result.

```text wrap theme={null}
@Claude investigate this alert: when it started, what changed around then, and what you'd look at first. Post findings here.
```

"When it started, what changed around then" points the work at diagnosis, and "post findings here" keeps the trail in the thread for whoever picks it up.

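The first two questions in the prompt can be sketched as code: walk back to the start of the current breach, then list the changes closest to that time. This is one plausible reading of the task rather than Claude's actual method. The function names, samples, change log, threshold, and 30-minute window are all assumptions.

```python
from datetime import datetime, timedelta
from typing import Optional


def onset(samples: list[tuple[datetime, float]], threshold: float) -> Optional[datetime]:
    """Return when the current breach began, or None if the latest sample is healthy."""
    start = None
    for ts, value in reversed(samples):  # Assumption: samples are in time order.
        if value <= threshold:
            break
        start = ts
    return start


def nearby_changes(changes: list[tuple[datetime, str]], start: datetime,
                   window: timedelta) -> list[str]:
    """Return the changes within `window` of `start`, closest first."""
    near = [c for c in changes if abs(c[0] - start) <= window]
    near.sort(key=lambda c: abs(c[0] - start))
    return [what for _, what in near]


# Hypothetical metric samples (every 10 minutes) and change log.
t0 = datetime(2025, 1, 1, 9, 0)
samples = [(t0 + timedelta(minutes=10 * i), v) for i, v in enumerate([0.2, 0.3, 1.4, 1.9])]
changes = [
    (t0 - timedelta(hours=3), "docs deploy"),
    (t0, "flag flip"),
    (t0 + timedelta(minutes=15), "checkout deploy"),
]

start = onset(samples, threshold=1.0)
if start is not None:
    print(start.strftime("%H:%M"))  # 09:20
    print(nearby_changes(changes, start, timedelta(minutes=30)))
    # ['checkout deploy', 'flag flip']
```

A change that lands close to the start time is a lead to check first, not proof of the cause.
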
### Start the diagnosis before anyone asks

Set this prompt up as a routine to combine the two patterns above: a scheduled check against the last known state, plus an investigation of anything that changed. The routine posts only when something has changed, not on every check.

```text wrap theme={null}
@Claude every two hours, check the alerting dashboard against its last state. For anything new, post when it started, what changed around then, and what to look at first.
```
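
The "post only on change" behavior can be modeled as a set difference between two snapshots. This is a minimal sketch, assuming each snapshot is the set of alert names currently firing; the `posts_for` function and the alert names are hypothetical, and Claude may track state differently.

```python
def posts_for(snapshots: list[set[str]]) -> list[list[str]]:
    """Return the alerts to investigate at each check (empty list = post nothing)."""
    last: set[str] = set()  # Assumption: nothing was firing before the first check.
    posts = []
    for current in snapshots:
        # Only alerts absent from the previous snapshot count as new.
        posts.append(sorted(current - last))
        last = current
    return posts


# Hypothetical dashboard state at four consecutive checks.
snapshots = [
    {"disk-full"},
    {"disk-full"},
    {"disk-full", "api-5xx"},
    {"api-5xx"},
]
print(posts_for(snapshots))  # [['disk-full'], [], ['api-5xx'], []]
```

Because the prompt asks about "anything new", the sketch stays quiet when an alert clears, as at the fourth check. If you also want to hear about recoveries, say so in the prompt.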

## Keep known false alarms out of Claude's checks

Open the channel's [**Configure** page](/docs/claude-tag/users/good-habits#configure-claude-for-a-channel). In the **Channel instructions** field, list the alerts your team already treats as false alarms, so Claude skips them.
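
The intended effect resembles a filter applied before a check reports anything. The sketch models it with glob patterns, which is an assumption for illustration: the field takes written instructions, and the alert names and the `worth_reporting` function are hypothetical.

```python
from fnmatch import fnmatchcase

# Hypothetical alerts the team already treats as false alarms.
KNOWN_FALSE_ALARMS = ["staging-*", "nightly-backup-cpu"]


def worth_reporting(firing: list[str]) -> list[str]:
    """Drop every alert whose name matches a known false-alarm pattern."""
    return [
        name for name in firing
        if not any(fnmatchcase(name, pattern) for pattern in KNOWN_FALSE_ALARMS)
    ]


firing = ["staging-latency", "api-5xx", "nightly-backup-cpu"]
print(worth_reporting(firing))  # ['api-5xx']
```

In the field itself, the same list might read: "Skip alerts from staging and the nightly backup CPU alert." Keep each entry narrow, since a broad one could also hide a real problem.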

## Related resources

- [Fix bugs](/docs/claude-tag/users/use-cases/fix-bugs): When the investigation should end in a pull request
- [Set up routines](/docs/claude-tag/users/proactivity): Schedules and event triggers
- [Claude on call](https://claude.com/blog/ai-ci-cd-on-call): How Anthropic runs Claude as first responder for CI/CD failures
- [On-call kit](https://github.com/anthropics/oncall-kit): Reference playbooks, templates, and guided setup for an on-call channel