# Work with your GitHub repositories
Source: https://claude.com/docs/claude-tag/users/use-cases/work-with-github

Claude Tag works with your GitHub repositories from Slack: it answers questions in-thread, subscribes to pull requests, and hands back chores as draft pull requests.

## How GitHub prompts work

This page is for engineers and anyone else with questions a repository can answer. Claude works with the GitHub repositories an admin granted for the channel. It reads the code to answer questions, watches pull requests you name, and hands back changes as draft pull requests.

Each prompt below is a Slack message. Paste it in the channel or thread where the question lives. Claude clones the repository into an isolated workspace, posts progress in that thread, and delivers the result there too.

Name the repository in the first message. A session starts with no repositories checked out and clones one when the request names it. Anything Claude opens on GitHub is authored by the Claude GitHub App, so it appears in your review queue like any other pull request.

> [!NOTE]
>
> An admin [grants a repository to the channels that need it](/docs/claude-tag/admins/attach-to-scope), and questions about the code work only in those channels. By default anyone in those channels can ask, and an admin can [restrict who can use Claude](/docs/claude-tag/admins/restrict-access#control-who-can-invoke-claude-tag).

## Check the channel's connections

Check that the channel has the connection below. Ask `@Claude what can you access from this channel?` and the reply also lists which repositories the channel can reach. An admin can [add a connection](/docs/claude-tag/admins/add-connections) the channel is missing.

| Connection | Examples | Why it matters here |
| :- | :- | :- |
| Code | GitHub | Required. Reads granted repositories and opens draft pull requests |

The GitHub connection lets Claude clone a repository. For GitLab, an admin [connects it with an access token](/docs/claude-tag/admins/connections/gitlab), and Claude reads projects, manages issues, and comments on merge requests through the GitLab API.

If Claude replies that a repository isn't configured, the repository wasn't granted for this channel. An admin can [verify GitHub access](/docs/claude-tag/admins/configure-github#verify-github-access). After the grant changes, start a fresh thread and name the repository in the first message.
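
One way to confirm a new grant is a small read-only request as the first message of the fresh thread. This is a suggested prompt, not a built-in command, and `acme/data-pipeline` stands in for your own repository.

```text wrap theme={null}
@Claude in acme/data-pipeline, list the top-level directories and the latest commit on the default branch.
```

A reply that names real directories and a real commit shows the channel can read the repository.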

## Prompts to paste

### Answer a repository question without interrupting the author

A question about how the code behaves arrives in the channel, and the person who wrote it is away. Claude clones the repository, reads the code, and posts the answer in the thread.

```text wrap theme={null}
@Claude in acme/data-pipeline, how does the export retry logic decide when to give up? Name the files involved.
```

Asking for the files involved attaches proof to the answer, so anyone in the thread can open them and check.

History questions work the same way. Ask when a behavior last changed, which commit changed it, and who to ask about it.

```text wrap theme={null}
@Claude in acme/data-pipeline, did the export retry behavior change recently? Find the commit that changed it, when it landed, and who wrote it.
```
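
You can spot-check an answer like this against your own clone. Here is a minimal sketch, assuming `git` is on your `PATH`. It shows one way to search history, not necessarily how Claude does it. The helper names, the file path, and the `MAX_RETRIES` constant are hypothetical.

```python
import subprocess
from typing import NamedTuple


class Commit(NamedTuple):
    sha: str
    date: str
    author: str
    subject: str


def parse_log(output: str) -> list[Commit]:
    """Parse tab-separated `git log` lines into Commit records."""
    # Split at most three times so tabs inside the subject stay intact.
    return [Commit(*line.split("\t", 3)) for line in output.splitlines() if line]


def commits_touching(repo: str, path: str, pattern: str) -> list[Commit]:
    """List commits whose diff adds or removes a line matching `pattern`."""
    result = subprocess.run(
        [
            "git", "-C", repo, "log", f"-G{pattern}", "--date=short",
            # Short hash, commit date, author name, subject.
            "--format=%h%x09%cd%x09%an%x09%s",
            "--", path,
        ],
        check=True,
        capture_output=True,
        text=True,
    )
    return parse_log(result.stdout)


# Hypothetical clone directory, path, and constant name:
# commits_touching("data-pipeline", "export/retry.py", "MAX_RETRIES")
```

The sketch uses `-G` rather than `-S` because `-S` only finds commits that change how many times a string appears, so it would miss a commit that changes the constant's value but keeps its name.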

The clone carries the repository's full commit history, so Claude answers history questions from the same checkout as code questions. If the repository keeps a `CODEOWNERS` file, Claude also reads it to answer questions about who owns a path.
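
For reference, a minimal `CODEOWNERS` file might look like the sketch below. The paths and team names are hypothetical.

```text wrap theme={null}
# Hypothetical paths and teams. The last matching pattern takes precedence.

# Default owners for anything not matched below.
*          @acme/data-platform

# Owners for specific top-level directories.
/export/   @acme/export-maintainers
/docs/     @acme/docs-writers
```

With this file, a file under `export/` belongs to `@acme/export-maintainers`, because that rule comes after the catch-all.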

### Stop refreshing a pull request

Your work is blocked on a pull request a teammate opened, and the only way to know it moved is to keep checking the page. Claude subscribes to the pull request and posts in the thread when it updates, whether Claude opened it or a person did.

```text wrap theme={null}
@Claude subscribe to PR #519 in acme/data-pipeline, the schema migration. When CI finishes or a review arrives, post here, and tag me if anything failed.
```

Claude reads the pull request's workflow runs and logs, so the post says whether checks passed or failed. Because the prompt asks for a tag only on failure, passing runs post to the thread without notifying you. To list or cancel a subscription later, see [Manage standing work](/docs/claude-tag/users/proactivity#manage-standing-work).
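
The rule the prompt sets up (always post, tag only on failure) can be sketched in a few lines. This models the request rather than Claude's implementation. The function, the check names, the `sam` handle, the message wording, and the choice of which conclusions count as failed are all assumptions.

```python
# Assumption: these GitHub check conclusions count as "anything failed".
FAILED = {"failure", "timed_out"}


def format_update(pr: int, checks: dict[str, str], requester: str) -> str:
    """Build a thread post, tagging the requester only when a check failed."""
    failed = sorted(name for name, result in checks.items() if result in FAILED)
    if failed:
        return f"@{requester} PR #{pr}: failed checks: {', '.join(failed)}"
    return f"PR #{pr}: no checks failed"


# Hypothetical check names and handle.
passing = format_update(519, {"lint": "success", "tests": "success"}, "sam")
failing = format_update(519, {"lint": "success", "tests": "failure"}, "sam")
print(passing)  # PR #519: no checks failed
print(failing)  # @sam PR #519: failed checks: tests
```

If cancelled runs matter to you, say so in the prompt, since "failed" doesn't obviously cover them.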

### Hand off the change you keep postponing

Small, well-understood changes sit on the list for weeks because they never become urgent. Docs drift from the code, a config key keeps its old name, a dependency stays a version behind. Describe one in a message, and it comes back as a draft pull request linked to the thread.

```text wrap theme={null}
@Claude in acme/data-pipeline, the CSV export docs still describe the old date format. Update them to match the code and open a draft PR. Done means CI is green and the PR links back here.
```

Writing a [definition of done](/docs/claude-tag/users/good-habits#give-every-task-a-definition-of-done) into the task lets the session check its own work. The change comes back as a draft pull request in your review queue, opened under Claude's own GitHub identity.
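
A useful definition of done breaks into conditions that are each true or false. The sketch below restates the prompt's conditions that way. It's an illustration, not how a session checks its work, and the function, its parameters, and the thread URL are hypothetical.

```python
def unmet_conditions(
    is_draft: bool, conclusions: list[str], pr_body: str, thread_url: str
) -> list[str]:
    """Return the parts of the definition of done that are still open."""
    unmet = []
    if not is_draft:
        unmet.append("PR is a draft")
    # Assumption: "green" means at least one check ran and all of them passed.
    if not conclusions or any(c != "success" for c in conclusions):
        unmet.append("CI is green")
    # Assumption: "links back here" means the thread URL is in the PR body.
    if thread_url not in pr_body:
        unmet.append("PR links back to the thread")
    return unmet


# Hypothetical thread URL.
THREAD = "https://example.slack.com/archives/C123/p456"
remaining = unmet_conditions(True, ["success", "failure"], f"See {THREAD}", THREAD)
print(remaining)  # ['CI is green']
```

A condition like "the docs read better" has no such check, which makes it a weaker stopping point than "CI is green".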

### Triage a suspected bug where the report arrives

A report arrives in the feedback channel, and nobody knows yet whether it's a bug. Claude investigates the repository and either explains the behavior or opens a draft fix.

```text wrap theme={null}
@Claude a user reports that exports drop rows with empty dates. In acme/data-pipeline, is that a bug or intended behavior? If it's a bug, open a draft PR with a fix; if it's intended, explain here what the code does.
```

Because the prompt asks for either a fix or an explanation, the thread gets an answer even when the behavior turns out to be intended. For more prompts that start from a bug report, see [Fix bugs](/docs/claude-tag/users/use-cases/fix-bugs).

### Hand off a change and follow its pull request in one message

You can combine the earlier prompts in a single message. The prompt below hands off a change, sets the definition of done, and asks Claude to subscribe to the pull request it opens.

```text wrap theme={null}
@Claude in acme/data-pipeline, the deprecation warnings in the export module still reference the removed legacy-dates option. Remove the stale warnings and open a draft PR. Done means CI is green and the PR links back here. Then subscribe to your own PR, and when CI finishes or a review arrives, post here and tag me if anything failed.
```

Claude opens the draft and then follows it the way it follows any pull request, because subscriptions work the same whether Claude opened the pull request or a person did. CI results and review activity arrive as posts in the thread, so you open GitHub only to review the finished change.

### Act on review comments and CI failures

Claude can watch a pull request and address CI failures, review comments, and change requests as they come in, until the pull request is ready to merge. You approve and merge.

```text wrap theme={null}
@Claude watch your PR #562 in acme/data-pipeline. When CI fails, fix it and push. When a review comment arrives, address it and push. Post here after each push saying what changed and why. Done means CI is green and every comment is addressed. I do the approving and merging.
```

> [!WARNING]
>
> If you don't want Claude to merge pull requests, turn on branch protection rules that restrict who can merge. These rules apply to Claude too. Claude can't approve a pull request it opened, but the person who asked for it can; to require a second approver, see [Require a second approval on Claude's pull requests](/docs/claude-tag/admins/configure-github#require-a-second-approval-on-claude%E2%80%99s-pull-requests). Also write "I do the approving and merging" into the task, as the example does. The task wording states your intent, but it's an instruction Claude can lose track of, not a control. The branch protection rule is what enforces it.
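
As a minimal sketch of such a rule, the script below builds a request body for GitHub's branch protection endpoint, `PUT /repos/{owner}/{repo}/branches/{branch}/protection`. It assumes an organization-owned repository, which push restrictions require. The `ci` check name and the `maintainers` team slug are hypothetical.

```python
import json


def protection_payload(checks: list[str], merge_teams: list[str]) -> dict:
    """Build a branch protection body that limits who can update the branch."""
    return {
        # Checks that must pass, on a branch that is up to date with its base.
        "required_status_checks": {"strict": True, "contexts": checks},
        # Apply the rules to repository administrators as well.
        "enforce_admins": True,
        "required_pull_request_reviews": {"required_approving_review_count": 1},
        # Only the listed teams are granted push access; no apps are listed.
        "restrictions": {"users": [], "teams": merge_teams, "apps": []},
    }


# Hypothetical check name and team slug.
payload = protection_payload(["ci"], ["maintainers"])
print(json.dumps(payload, indent=2))
```

Save the output as `protection.json` and apply it with `gh api --method PUT repos/acme/data-pipeline/branches/main/protection --input protection.json`, assuming `main` is the branch to protect. Review the branch's current settings first, because the request can overwrite them.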

Ask for a post after each push so you can follow the pull request from the thread instead of opening GitHub.

## Repository instructions in CLAUDE.md

If your repository has conventions Claude should follow, such as file layout, pull request labels, or dependencies to install, add them to a `CLAUDE.md` file at the repository root. When Claude clones the repository into a session, the repository's `CLAUDE.md`, `.claude/CLAUDE.md`, and `.claude/rules/*.md` files load on the next turn, so the guidance arrives without further prompting. Skills in the repository's `.claude/skills/` folder load too, so Claude can use them in any session that has the repository. Anyone with write access to the repository can edit these files, and the edits reach every session that works in that repository, from any channel.
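
To see which of your files sit in those three locations, a short script is enough. This sketch only matches the paths named above, leaves skills out, and says nothing about load order. The helper name and the sample files are hypothetical.

```python
import tempfile
from pathlib import Path


def instruction_files(repo: Path) -> list[str]:
    """List existing files at the three instruction locations."""
    candidates = [repo / "CLAUDE.md", repo / ".claude" / "CLAUDE.md"]
    candidates += sorted((repo / ".claude" / "rules").glob("*.md"))
    return [p.relative_to(repo).as_posix() for p in candidates if p.is_file()]


# Build a throwaway repository layout with hypothetical file names.
with tempfile.TemporaryDirectory() as tmp:
    root = Path(tmp)
    for name in ("CLAUDE.md", ".claude/rules/labels.md", "docs/notes.md"):
        path = root / name
        path.parent.mkdir(parents=True, exist_ok=True)
        path.write_text("placeholder\n")
    found = instruction_files(root)

print(found)  # ['CLAUDE.md', '.claude/rules/labels.md']
```

`docs/notes.md` doesn't appear because it's outside the listed locations.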

Each session runs in an isolated sandbox with a standard set of preinstalled tools. Two threads are two sessions with two separate sandboxes. If the repository needs a tool that the standard set doesn't include, such as a language runtime or a database client, add the install commands to `CLAUDE.md`, and Claude [runs them when its work needs them](/docs/claude-tag/admins/configure-github#install-project-dependencies).
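
A `CLAUDE.md` that covers conventions and setup might look like this sketch. The directory names, the label, and the commands are hypothetical, and it assumes a Python project and a sandbox where `apt-get` and `pip` are available and allowed.

```text wrap theme={null}
<!-- Hypothetical example: replace the paths, label, and commands with your own. -->

# Conventions

- Export code lives in `export/`, and its tests live in `tests/export/`.
- Add the `area:export` label to pull requests that touch `export/`.

# Setup

Install these before running tests that need the database:

    apt-get update && apt-get install -y postgresql-client
    pip install -r requirements-dev.txt
```

Saying when each command is needed helps, because every new thread starts from its own sandbox.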

> [!NOTE]
>
> A `CLAUDE.md` is guidance rather than a gate. If a pull request must carry a label or pass a check, make that a repository rule. For where `CLAUDE.md` sits among channel memory, channel instructions, and skills, see [Teach Claude something that sticks](/docs/claude-tag/users/good-habits#teach-claude-something-that-sticks).
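
One way to turn a label convention into a gate is a CI step that fails when the label is missing. This is a minimal sketch, assuming it runs in a GitHub Actions workflow triggered by `pull_request` events. The `area:export` label and the function name are hypothetical.

```python
import json
import os
import sys

REQUIRED_LABEL = "area:export"  # Hypothetical label name.


def has_label(event: dict, required: str) -> bool:
    """Check whether a pull_request event payload carries the label."""
    labels = event.get("pull_request", {}).get("labels", [])
    return any(label["name"] == required for label in labels)


# GitHub Actions sets these variables; elsewhere this block is skipped.
if os.environ.get("GITHUB_EVENT_NAME") == "pull_request":
    with open(os.environ["GITHUB_EVENT_PATH"], encoding="utf-8") as f:
        if not has_label(json.load(f), REQUIRED_LABEL):
            # Exiting with a message returns a nonzero status and fails the job.
            sys.exit(f"Missing required label: {REQUIRED_LABEL}")
```

The step only blocks a merge once its job is a required status check on the branch. Include the `labeled` and `unlabeled` activity types in the workflow trigger so the check reruns when labels change.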

## Related resources

- [Fix bugs](/docs/claude-tag/users/use-cases/fix-bugs): Prompts to fix a reported bug, watch a bug channel, and more
- [Set up routines](/docs/claude-tag/users/proactivity): Pull request subscriptions and other standing work