# Work from your own channel
Source: https://claude.com/docs/claude-tag/users/use-cases/your-own-channel

Create a Slack channel for just you and Claude Tag, and run your work from it. The examples cover scratch questions, digests of channels you don't follow, a weekly status digest, follow-ups chased until they close, and a handoff that covers your time away.

A channel with just you and Claude in it works the same way any other channel does. This page is for anyone who wants a place for work that doesn't belong in any specific team's channel, like half-formed questions, personal digests, and the things you said you'd do.

## Your own channel versus a DM

A one-to-one DM is the other place to work alone with Claude, and the two surfaces run on different accounts. A DM session runs with your own claude.ai connectors, the work is attributed to you (pull requests excepted; the Claude GitHub App authors those), and usage bills to your seat. What Claude does there sits outside channel and workspace memory.

Your own channel runs with the connections an admin set for it, usage bills to the organization, and what Claude learns there accumulates as [channel memory](/docs/claude-tag/users/memory) that later threads build on. [Routines](/docs/claude-tag/users/proactivity) can post there on a schedule. When scratch work turns into a team task, the thread is ready to [hand to a teammate](#hand-a-thread-to-a-teammate).

Pick a DM for personal tasks on your own connections, or for data that shouldn't run through a shared channel connection. Pick your own channel for standing work, and for anything you might later hand off or show someone. [Pick the right surface](/docs/claude-tag/users/good-habits#pick-the-right-surface) compares both against a team channel.
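The choice reads as a short decision rule. Here is a minimal sketch of it; the function and its parameters are hypothetical, and both the order of the checks and the fallback are assumptions, since the guidance above doesn't rank the criteria.

```python wrap theme={null}
def pick_surface(
    *,
    keep_off_shared_connection: bool = False,
    standing_work: bool = False,
    might_share: bool = False,
    uses_my_connections: bool = False,
) -> str:
    """Hypothetical helper: suggest a DM or your own channel for a task."""
    # Assumption: data sensitivity outranks every other criterion.
    if keep_off_shared_connection:
        return "dm"
    # Standing work and anything you might hand off belong in your channel.
    if standing_work or might_share:
        return "own channel"
    # Personal tasks on your own claude.ai connectors fit a DM.
    if uses_my_connections:
        return "dm"
    # Assumption: plain scratch work defaults to your own channel.
    return "own channel"


print(pick_surface(standing_work=True))  # own channel
print(pick_surface(keep_off_shared_connection=True, might_share=True))  # dm
```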

## Set up the channel

1. Create a Slack channel and add Claude with `/invite @Claude`. Make the channel public unless the work needs to be private, so teammates can find and join the work. Either way, the channel keeps its own [memory](/docs/claude-tag/users/memory).
2. Check what the channel can reach by asking `@Claude what can you access from this channel?` None of the prompts below require a connection, but an admin can [add a connection](/docs/claude-tag/admins/add-connections) your work needs, like the issue tracker or GitHub.
3. Tell Claude how the channel should behave and ask it to remember, as in `@Claude remember for this channel: keep replies short, and format digests as tables`. Later sessions in the channel start from what you saved.

## Prompts to paste

Each prompt below is a Slack message. You paste it in your channel, Claude works with the channel's history and connections, and the result lands in that thread.

### Ask scratch questions

When a question is half-formed, or the answer matters only to you, ask it here instead of in a team channel.

```text wrap theme={null}
@Claude summarize the last week of #product-feedback and pull out anything about the export flow.
```

You can name any public channel from here, since Claude's Slack search covers public channels in this workspace. To read a channel's full history rather than only what search finds, Claude also needs to be a member of that channel. The answers stay in your channel, where later sessions can read them.

### Get a digest of channels you don't follow

Some channels matter to your work a few times a month, not daily. Have Claude watch them and post here when something is relevant.

```text wrap theme={null}
@Claude watch #product-announce, #eng-announce, and #design-announce. Once a day, post here anything relevant to the billing migration. Skip days with nothing.
```

Naming both the channels and the topic keeps the watch useful, and skipping empty days keeps this channel readable. Instead of skimming three announcement channels yourself, you read at most one post a day here.
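The prompt amounts to two filters (channel and topic) plus a rule for empty days. The sketch below models that shape, not how Claude does it: `Message`, `daily_post`, and the sample messages are hypothetical, and a case-insensitive keyword match stands in for Claude's judgment of what's relevant.

```python wrap theme={null}
from dataclasses import dataclass
from typing import Iterable, Optional

# The three channels named in the prompt.
WATCHED = {"#product-announce", "#eng-announce", "#design-announce"}


@dataclass(frozen=True)
class Message:
    """Hypothetical stand-in for one Slack message from today."""

    channel: str
    text: str


def daily_post(messages: Iterable[Message], topic: str) -> Optional[str]:
    """Return one combined post, or None on a day with nothing relevant."""
    # Assumption: a keyword match approximates "relevant to the topic".
    hits = [
        f"{m.channel}: {m.text}"
        for m in messages
        if m.channel in WATCHED and topic.lower() in m.text.lower()
    ]
    return "\n".join(hits) if hits else None


# Made-up messages for illustration.
today = [
    Message("#eng-announce", "Billing migration dry run is scheduled"),
    Message("#design-announce", "New icon set is live"),  # off topic
    Message("#random", "billing migration jokes"),  # unwatched channel
]
print(daily_post(today, "billing migration"))
# #eng-announce: Billing migration dry run is scheduled
```

Drop the topic and every announcement comes through; drop the empty-day rule and you get a post even when there is nothing to read.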

### Track your week

Open threads pile up here the way they do in any project channel. A scheduled digest posts a weekly summary of where they all stand.

```text wrap theme={null}
@Claude every Friday at 3pm Pacific, post a digest of this channel: what closed this week, what's still open, and what hasn't moved in five days. Skip anything with a ✅ reaction.
```

Give the digest a concrete threshold, like five days without movement, and stalled work shows up without you asking for it. React ✅ to anything you consider done, and the digest drops it. Include the timezone in the message, since schedules run in UTC. To list, edit, or cancel scheduled work later, see [Manage standing work](/docs/claude-tag/users/proactivity#manage-standing-work).
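To see what the threshold and the timezone each change, here is a rough model of the digest rules, not Claude's implementation. `Thread`, `digest`, and the sample threads are hypothetical. It assumes "this week" means the last seven days and that a stalled thread is listed only once, and it uses fixed offsets for Pacific time (UTC-7 in daylight time, UTC-8 in standard time).

```python wrap theme={null}
from dataclasses import dataclass
from datetime import datetime, timedelta, timezone
from typing import Optional

PDT = timezone(timedelta(hours=-7))  # Pacific daylight time
PST = timezone(timedelta(hours=-8))  # Pacific standard time


@dataclass(frozen=True)
class Thread:
    """Hypothetical stand-in for one thread in your channel."""

    title: str
    last_activity: datetime
    closed_at: Optional[datetime] = None
    checked: bool = False  # True once it has a ✅ reaction


def digest(threads, now, stale_after=timedelta(days=5)):
    """Sort threads into the three sections the prompt asks for."""
    sections = {"closed": [], "open": [], "stalled": []}
    for t in threads:
        if t.checked:
            continue  # a ✅ drops the thread from every section
        if t.closed_at is not None:
            # Assumption: "this week" is the seven days before the digest.
            if now - t.closed_at <= timedelta(days=7):
                sections["closed"].append(t.title)
        elif now - t.last_activity >= stale_after:
            sections["stalled"].append(t.title)
        else:
            sections["open"].append(t.title)
    return sections


# Friday 3pm Pacific falls at a different UTC hour in summer and winter.
summer = datetime(2025, 7, 11, 15, tzinfo=PDT)
winter = datetime(2025, 1, 10, 15, tzinfo=PST)
print(summer.astimezone(timezone.utc).strftime("%H:%M"))  # 22:00
print(winter.astimezone(timezone.utc).strftime("%H:%M"))  # 23:00

# Made-up threads for illustration.
day = timedelta(days=1)
threads = [
    Thread("export bug", summer - 2 * day, closed_at=summer - 2 * day),
    Thread("runbook", summer - day),
    Thread("dashboard", summer - 6 * day),
    Thread("old question", summer - 9 * day, checked=True),
]
print(digest(threads, summer))
# {'closed': ['export bug'], 'open': ['runbook'], 'stalled': ['dashboard']}
```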

### Hand a thread to a teammate

Scratch work sometimes turns into a team task. Suppose a thread in this channel started as a half-formed question about the export flow, grew into a reproducible bug, and the fix now belongs to your teammate Marta. That thread is ready to share as it stands, because anyone in the channel can steer a session by replying in it. Invite Marta to the channel (for a public channel, sharing the thread link works too) and ask for a handoff summary in the thread.

```text wrap theme={null}
@Claude summarize this thread for Marta: what's been tried, what's decided, and what's still open.
```

The summary gives Marta the state of the work in one message, with the full history above it. From there she can continue the thread without mentioning `@Claude` again or starting over.

If the work belongs in a team channel rather than yours, fork the thread there instead of inviting Marta in. Claude starts a new thread in the channel you name with your thread as background, and leaves a link in your channel so you can follow along.

```text wrap theme={null}
@Claude !fork #export-team summarize the export-flow bug for the team: what's been tried, what's decided, and what's still open.
```

The target must be a public channel that both you and Claude are in, and your own channel must be public for the fork to run. See [Fork a thread](/docs/claude-tag/users/commands#fork-a-thread).
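Those requirements make a four-item checklist you can run through before forking. This is a minimal sketch of the checklist only; `Channel`, `fork_blockers`, the messages, and the `#my-work` channel name are hypothetical and aren't output from Claude or Slack.

```python wrap theme={null}
from dataclasses import dataclass


@dataclass(frozen=True)
class Channel:
    """Hypothetical stand-in for a Slack channel."""

    name: str
    public: bool
    members: frozenset


def fork_blockers(source: Channel, target: Channel, you: str) -> list:
    """List unmet fork requirements; an empty list means all are met."""
    checks = [
        (source.public, f"{source.name} must be public"),
        (target.public, f"{target.name} must be public"),
        (you in target.members, f"you must be in {target.name}"),
        ("Claude" in target.members, f"Claude must be in {target.name}"),
    ]
    return [problem for ok, problem in checks if not ok]


# Assumption: "#my-work" is a made-up name for your own channel.
mine = Channel("#my-work", public=False, members=frozenset({"you", "Claude"}))
team = Channel("#export-team", public=True, members=frozenset({"you", "Marta"}))
print(fork_blockers(mine, team, "you"))
# ['#my-work must be public', 'Claude must be in #export-team']
```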

### Chase your open follow-ups

Claude can track work you've committed to and might otherwise forget. When you agree to do something in another channel, forward that message to this channel, or post a short note here describing the commitment. If Claude can check the work through this channel's connections, like a pull request review you owe, include the link.

Then schedule a weekly sweep.

```text wrap theme={null}
@Claude every Monday at 9am Pacific, read this channel and post one line per thing I said I'd do that isn't done yet, with how long it's been open. Check anything linked before calling it done. Keep listing each item until I mark it with a ✅.
```

Monday's post lists each commitment in this channel that isn't done yet. React ✅ when you finish one and it drops off the list. Everything else comes back the next Monday.
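One way to read the sweep's rules is sketched below. `Commitment`, `weekly_sweep`, and the sample items are hypothetical. Your ✅ is the one thing that removes an item.

```python wrap theme={null}
from dataclasses import dataclass
from datetime import date
from typing import Iterable, Optional


@dataclass(frozen=True)
class Commitment:
    """Hypothetical stand-in for something you said you'd do."""

    text: str
    posted: date
    link: Optional[str] = None
    checked: bool = False  # True once you react ✅


def weekly_sweep(
    items: Iterable[Commitment],
    today: date,
) -> list:
    """Return one line per commitment that has no ✅ yet."""
    lines = []
    for item in items:
        if item.checked:
            continue  # only your ✅ takes an item off the list
        line = f"{item.text} (open {(today - item.posted).days} days)"
        lines.append(line)
    return lines


# Made-up commitments; the link is a placeholder URL.
items = [
    Commitment("review PR", date(2025, 7, 2), link="https://example.com/pr"),
    Commitment("send notes", date(2025, 7, 10)),
    Commitment("book room", date(2025, 7, 1), checked=True),
]
report = weekly_sweep(items, date(2025, 7, 14))
```

Here `report` has two lines: the review, open 12 days, and the notes, open 4 days.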

## Cover your time away

Your channel can cover for you while you're out. Before you leave, post one handoff message here and pin it. Say who's covering, where each piece of work stands, where to point people, and what should stay untouched until you're back. In the same message, tell Claude to answer from it and to pause the channel's standing work.

```text wrap theme={null}
@Claude I'm out next week and Marta is covering. Where things stand: the billing migration is waiting on legal, the dashboard rebuild is paused until the design review closes, and the onboarding runbook is pinned in this channel. Leave the pricing config alone until I'm back. While I'm out, when anyone asks here, answer from this message and the channel's history. Pause this channel's scheduled posts until I say I'm back.
```

While you're out, a teammate who needs to know where a piece of work stands, or who owns it, tags `@Claude` in your channel and gets the answer from the pinned handoff message, the channel's history, and [channel memory](/docs/claude-tag/users/memory). If you set a Slack status or an out-of-office reply, point people to this channel in it.

The pause covers this channel's own routines, like the Friday digest and the Monday sweep this page sets up, so scheduled posts stop piling up unread. Anyone in the channel can [list, edit, or disable its standing work](/docs/claude-tag/users/proactivity#manage-standing-work), so a teammate can turn a routine back on early if the coverage needs it.

On your first morning back, ask Claude to catch you up.

```text wrap theme={null}
@Claude I'm back. Turn this channel's scheduled posts back on, and post one list of what needs me first, in priority order, built from what happened here while I was away.
```

The reply is one list built from what happened here while you were away, ordered by what needs your attention first.

## Related resources

> [Set up routines](/docs/claude-tag/users/proactivity)
>
> List, edit, or disable the standing work this page sets up

> [Good habits](/docs/claude-tag/users/good-habits)
>
> Pick the right surface and write tasks that close